---
title: Agent Skills
url: https://platform.claude.com/docs/en/agents-and-tools/agent-skills/overview
description: Agent Skills are modular capabilities that extend Claude's functionality. Each Skill packages instructions, metadata, and optional resources (scripts, templates) that Claude uses automatically when relevant.
featureMetadata:
  status: stable
  zdr:
    eligibility: not-eligible
    note: Skill data retained according to standard policy.
  supportedModels:
    - claude-fable-5-2
    - claude-mythos-5-2
    - claude-fable-5-1
    - claude-mythos-5-1
    - claude-fable-5
    - claude-mythos-5
    - claude-mythos-preview
    - claude-opus-5-6
    - claude-opus-5-5
    - claude-opus-5
    - claude-sonnet-5-6
    - claude-sonnet-5-5
    - claude-sonnet-5
    - claude-haiku-5-5
    - claude-haiku-4-5-20251001
    - claude-opus-4-8
    - claude-opus-4-7
    - claude-opus-4-6
    - claude-sonnet-4-6
    - claude-opus-4-5-20251101
  supportedPlatforms:
    Claude API: stable
    Claude Platform on AWS: stable
    Claude Models on Google Cloud (Anthropic managed): stable
    Microsoft Foundry (hosted on Anthropic):
      availability: stable
      note: Hosted on Anthropic deployments only; the skill version download endpoint (`GET /v1/skills/{skill_id}/versions/{version}/content`) is not supported on Foundry.
---

**API support**: Usage differs by product.

* **Messages API**: List each Skill’s `type` and `skill_id` in `container.skills`, and include the code execution tool, whose container the Skills run in.
* **Managed Agents**: Attach Skills in the agent’s `skills` array, or load them from a GitHub repository mounted on the session.

## Why use Skills

Skills are reusable, filesystem-based resources that give Claude domain-specific expertise: workflows, context, and best practices that turn a general-purpose agent into a specialist. Unlike prompts (conversation-level instructions for one-off tasks), Skills load on demand, so you don’t have to repeat the same guidance across conversations.

**Key benefits:**

* **Specialize Claude:** Tailor capabilities for domain-specific tasks
* **Reduce repetition:** Create once, use automatically
* **Compose capabilities:** Combine Skills for complex, multistep tasks

<Note>
  For more on the architecture and real-world applications of Agent Skills, see the engineering blog post [Equipping agents for the real world with Agent Skills](https://www.anthropic.com/engineering/equipping-agents-for-the-real-world-with-agent-skills).
</Note>

## Using Skills

Anthropic provides pre-built Agent Skills for common document tasks (PowerPoint, Excel, Word, PDF), and you can create your own custom Skills. Both work the same way: once a Skill is available in your environment, Claude uses it automatically when relevant to your request.

**Pre-built Agent Skills** are available on claude.ai, the Claude API, and [some cloud platforms](https://platform.claude.com/docs/en/agents-and-tools/agent-skills/overview#feature-availability). For the list of Skills, see [Available Skills](https://platform.claude.com/docs/en/agents-and-tools/agent-skills/overview#available-skills).

**Custom Skills** let you package domain expertise and organizational knowledge. Create them in Claude Code, upload them through the [Skills API](https://platform.claude.com/docs/en/build-with-claude/skills-guide), or add them in claude.ai settings.

<Note>
  **Get started:**

  * For pre-built Agent Skills: See the [quickstart tutorial](https://platform.claude.com/docs/en/agents-and-tools/agent-skills/quickstart) to start using PowerPoint, Excel, Word, and PDF Skills in the API
  * For custom Skills: See the [Agent Skills Cookbook](https://platform.claude.com/cookbook/skills-notebooks-01-skills-introduction) to learn how to create your own Skills
</Note>

## How Skills work

Skills use Claude’s virtual machine (VM) environment to provide capabilities that prompts alone can’t. Because Claude has filesystem access in that VM, a Skill can exist as a directory of instructions, executable code, and reference materials, organized like an onboarding guide you’d create for a new team member.

This filesystem-based architecture enables **progressive disclosure:** Claude loads information in stages as needed, rather than loading everything into context up front.

Skills can contain three types of content, each loaded at a different time:

### Level 1: Metadata (always loaded)

The Skill’s YAML frontmatter provides discovery information:

```yaml
---
name: pdf-processing
description: Extract text and tables from PDF files, fill forms, merge documents. Use when working with PDF files or when the user mentions PDFs, forms, or document extraction.
---
```

Claude loads this metadata at startup and includes it in the system prompt. The `description` is what Claude matches your request against when determining whether to trigger the Skill, so it must say both what the Skill does and when to use it. You can install many Skills at little context cost: until a Skill is triggered, only its name and description occupy context.
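
The following minimal sketch shows the idea behind Level 1 loading: read only the frontmatter of each `SKILL.md` and stop before the body. The helpers `read_metadata` and `skill_index` are hypothetical, and the parser assumes single-line `key: value` fields. It illustrates the concept and is not how Claude’s products implement discovery.

```python
import tempfile
from pathlib import Path


def read_metadata(skill_md: Path) -> dict[str, str]:
    """Return the frontmatter fields without parsing the body (hypothetical helper)."""
    fields = {}
    with skill_md.open(encoding="utf-8") as f:
        if f.readline().strip() != "---":
            raise ValueError(f"{skill_md} has no frontmatter")
        for line in f:
            if line.strip() == "---":
                break  # Closing delimiter: skip the body
            # Assumption: every field is a single-line "key: value" pair
            key, _, value = line.partition(":")
            fields[key.strip()] = value.strip()
    return fields


def skill_index(skills_dir: Path) -> list[str]:
    """Build one "name - description" line per Skill directory (hypothetical helper)."""
    entries = [read_metadata(p) for p in sorted(skills_dir.glob("*/SKILL.md"))]
    return [f"{e['name']} - {e['description']}" for e in entries]


with tempfile.TemporaryDirectory() as tmp:
    skill = Path(tmp) / "pdf-processing"
    skill.mkdir()
    (skill / "SKILL.md").write_text(
        "---\nname: pdf-processing\n"
        "description: Extract text from PDFs. Use when working with PDF files.\n"
        "---\n# PDF Processing\nLong instructions go here.\n",
        encoding="utf-8",
    )
    index = skill_index(Path(tmp))

print("\n".join(index))
```

However long the body grows, each Skill contributes only one short line to the index.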

### Level 2: Instructions (loaded when triggered)

The main body of `SKILL.md` contains procedural knowledge, such as workflows, best practices, and guidance:

````markdown
# PDF Processing

## Quick start

Use pdfplumber to extract text from PDFs:

```python
import pdfplumber

with pdfplumber.open("document.pdf") as pdf:
    text = pdf.pages[0].extract_text()
```

For advanced form filling, see [FORMS.md](FORMS.md).
````

When you request something that matches a Skill’s description, Claude reads `SKILL.md` from the filesystem using bash. Only then does this content enter the context window.
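
As a rough illustration of that step, this sketch keeps a list of strings as a stand-in for the context window and appends the file’s contents only after a `cat` command runs. The `bash` helper and the `context` list are assumptions made for this example, and it assumes `bash` is available on the machine.

```python
import shlex
import subprocess
import tempfile
from pathlib import Path


def bash(command: str) -> str:
    """Run a shell command and return its stdout (hypothetical stand-in for a bash tool)."""
    result = subprocess.run(
        ["bash", "-c", command], capture_output=True, text=True, check=True
    )
    return result.stdout


# Assumption: a list of strings stands in for the context window
context = ["pdf-processing - Extract text and tables from PDF files"]

with tempfile.TemporaryDirectory() as tmp:
    skill_md = Path(tmp) / "SKILL.md"
    skill_md.write_text(
        "# PDF Processing\nUse pdfplumber to extract text.\n", encoding="utf-8"
    )

    # The file is on disk, but only the metadata line is in context
    before_trigger = list(context)

    # Triggering the Skill reads the file and adds its contents to context
    context.append(bash(f"cat {shlex.quote(str(skill_md))}"))

print(context)
```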

### Level 3: Resources and code (loaded as needed)

Skills can bundle additional materials:

* `pdf-processing/`
  * `SKILL.md` (main instructions)
  * `FORMS.md` (form-filling guide)
  * `REFERENCE.md` (detailed API reference)
  * `scripts/`
    * `fill_form.py` (utility script)

**Instructions:** Additional Markdown files (`FORMS.md`, `REFERENCE.md`) containing specialized guidance and workflows

**Code:** Executable scripts (`fill_form.py`, `validate.py`) that Claude runs using bash, providing deterministic operations without loading their code into context

**Resources:** Reference materials such as database schemas, API documentation, templates, or examples

Claude accesses these files only when they are referenced. Each content type has a different strength: instructions for flexible guidance, code for reliability, and resources for factual lookup.
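
Because bundled files are reached through references, it can help to compare what `SKILL.md` links to against what the directory contains. This is a minimal sketch, assuming references are written as inline Markdown links. The `check_references` helper and the `TABLES.md` filename are hypothetical.

```python
import re
import tempfile
from pathlib import Path

# Assumption: references are inline Markdown links such as [FORMS.md](FORMS.md)
LINK = re.compile(r"\[[^\]]*\]\(([^)\s]+)\)")


def check_references(skill_dir: Path) -> dict[str, list[str]]:
    """Compare links in SKILL.md with bundled files (hypothetical helper)."""
    text = (skill_dir / "SKILL.md").read_text(encoding="utf-8")
    # Keep local targets only, and drop any #fragment suffix
    linked = {
        target.split("#")[0]
        for target in LINK.findall(text)
        if "://" not in target and not target.startswith("#")
    }
    bundled = {
        p.relative_to(skill_dir).as_posix() for p in skill_dir.rglob("*") if p.is_file()
    } - {"SKILL.md"}
    return {"broken": sorted(linked - bundled), "unlinked": sorted(bundled - linked)}


with tempfile.TemporaryDirectory() as tmp:
    skill = Path(tmp)
    (skill / "SKILL.md").write_text(
        "See [FORMS.md](FORMS.md) and [TABLES.md](TABLES.md).\n", encoding="utf-8"
    )
    (skill / "FORMS.md").write_text("Form-filling guide\n", encoding="utf-8")
    (skill / "REFERENCE.md").write_text("API reference\n", encoding="utf-8")
    report = check_references(skill)

print(report)  # {'broken': ['TABLES.md'], 'unlinked': ['REFERENCE.md']}
```

The check misses files mentioned in plain text, such as a script named in a command, so treat the `unlinked` list as a prompt for review.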

| Level | When loaded | Token cost | Content |
| ----- | ----- | ----- | ----- |
| **Level 1: Metadata** | Always (at startup) | \~100 tokens per Skill | `name` and `description` from YAML frontmatter |
| **Level 2: Instructions** | When Skill is triggered | Under 5k tokens | `SKILL.md` body with instructions and guidance |
| **Level 3: Resources and code** | As needed | None until accessed | Bundled files. Reference files load into context when read. Scripts run through bash, and only their output enters context. |

Progressive disclosure ensures only relevant content occupies the context window at any given time.
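
A rough estimate based on the table’s figures shows the effect. This sketch treats 100 tokens of metadata and 5,000 tokens of instructions per Skill as fixed values, although the table gives them as an approximation and an upper bound. The counts (50 installed, 1 triggered) are hypothetical, and Level 3 content is ignored.

```python
METADATA_TOKENS = 100  # Approximate Level 1 cost per Skill
INSTRUCTION_TOKENS = 5_000  # Assumption: the Level 2 upper bound, used as a fixed cost


def progressive_cost(installed: int, triggered: int) -> int:
    """Metadata for every Skill, plus instructions for triggered Skills only."""
    return installed * METADATA_TOKENS + triggered * INSTRUCTION_TOKENS


def upfront_cost(installed: int) -> int:
    """Metadata and instructions for every Skill, loaded at startup."""
    return installed * (METADATA_TOKENS + INSTRUCTION_TOKENS)


# Hypothetical setup: 50 Skills installed, 1 triggered
print(progressive_cost(50, 1))  # 10000
print(upfront_cost(50))  # 255000
```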

### The Skills architecture

Skills run in a code execution environment where Claude can access the filesystem, run bash commands, and execute code. Each Skill is a directory on a virtual machine, and Claude interacts with it using the same bash commands you’d use to navigate files on your computer.

<Frame>
  ![Agent Skills architecture, showing how Skills integrate with the agent's configuration and virtual machine](https://platform.claude.com/docs/images/agent-skills-architecture.svg)

  * Agent + Skills + Computer
  * Agent configuration
    * Core system prompt
    * Equipped Skills: bigquery, docx, nda-review, pdf, pptx, xlsx, and more
    * Equipped MCP servers (1, 2, and 3), which connect to the remote MCP servers
  * Remote MCP servers (elsewhere on the internet): MCP servers 1, 2, and 3
  * “Use computer” connection from the agent configuration to the agent virtual machine
  * Agent virtual machine
    * Bash, Python, and Node.js
    * File system, where the contents of the Skill directories live
      * `skills/bigquery/`: `SKILL.md`, `datasources.md`, `rules.md`
      * `skills/docx/`: `SKILL.md`, `ooxml/` (containing `spec.md` and `editing.md`)
      * `skills/nda-review/`: `SKILL.md`
      * `skills/pdf/`: `SKILL.md`, `forms.md`, `reference.md`, `extract_fields.py`
      * And more
</Frame>

**How Claude accesses Skill content:**

When a Skill is triggered, Claude uses bash to read `SKILL.md` from the filesystem, bringing its instructions into the context window. If those instructions reference other files (such as `FORMS.md` or a database schema), Claude reads those files too using additional bash commands. When instructions mention executable scripts, Claude runs them through bash and receives only the output (the script code itself never enters context).

**What this architecture makes possible:**

* **On-demand file access:** Claude reads only the files each task needs. A Skill can include dozens of reference files, but if your task only needs the sales schema, that’s the one file Claude loads. The rest stay on the filesystem and cost zero tokens.
* **Efficient script execution:** When Claude runs `validate_form.py`, the script’s code never loads into the context window. Only its output (such as “Validation passed” or a specific error message) consumes tokens, which makes scripts far more efficient than having Claude generate equivalent code during the task.
* **No practical limit on bundled content:** Files don’t consume context until accessed, so Skills can include comprehensive API documentation, large datasets, or extensive examples. There’s no context penalty for bundled content that isn’t used.
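
The script execution benefit can be sketched by running a bundled script in a separate process and keeping only what it prints. The contents of `validate_form.py`, its required fields, and the `run_validation` helper are all hypothetical.

```python
import json
import subprocess
import sys
import tempfile
from pathlib import Path

# Hypothetical contents of validate_form.py
SCRIPT = '''
import json
import sys

REQUIRED = ("name", "date", "amount")
with open(sys.argv[1], encoding="utf-8") as f:
    data = json.load(f)
missing = [field for field in REQUIRED if field not in data]
print("Missing fields: " + ", ".join(missing) if missing else "Validation passed")
'''


def run_validation(form: dict) -> str:
    """Run the script in a subprocess and return only its stdout (hypothetical helper)."""
    with tempfile.TemporaryDirectory() as tmp:
        script = Path(tmp) / "validate_form.py"
        data = Path(tmp) / "form.json"
        script.write_text(SCRIPT, encoding="utf-8")
        data.write_text(json.dumps(form), encoding="utf-8")
        result = subprocess.run(
            [sys.executable, str(script), str(data)],
            capture_output=True,
            text=True,
            check=True,
        )
    return result.stdout.strip()


print(run_validation({"name": "A", "date": "B", "amount": 1}))  # Validation passed
print(run_validation({"name": "A"}))  # Missing fields: date, amount
```

A script that prints one short, specific line keeps its context cost low and still tells Claude what to fix.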

### Example: Loading a PDF processing Skill

Here’s how Claude loads and uses the custom `pdf-processing` Skill from the earlier examples (not the pre-built `pdf` Skill):

1. **Startup:** System prompt includes: `pdf-processing - Extract text and tables from PDF files, fill forms, merge documents. Use when working with PDF files or when the user mentions PDFs, forms, or document extraction.`
2. **User request:** “Extract the text from this PDF and summarize it.”
3. **Claude calls:** `bash: cat pdf-processing/SKILL.md` → Instructions loaded into context.
4. **Claude determines:** Form filling is not needed, so Claude doesn’t read `FORMS.md`.
5. **Claude completes the task:** Uses the instructions from `SKILL.md`.
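
Steps 3 and 4 can be sketched as two nested decisions about which files to read. Claude makes these decisions by reasoning about the request; the keyword checks here are a simplified stand-in for that judgment, and `files_read` is a hypothetical helper.

```python
import re


def files_read(request: str) -> list[str]:
    """List the Skill files a request would cause to be read (hypothetical helper)."""
    # Assumption: keyword matching stands in for Claude's judgment
    words = set(re.findall(r"[a-z]+", request.lower()))
    reads = []
    if words & {"pdf", "pdfs"}:
        # Step 3: the request matches the description, so read the instructions
        reads.append("pdf-processing/SKILL.md")
        if words & {"form", "forms", "fill"}:
            # Step 4: follow the reference only when the task involves forms
            reads.append("pdf-processing/FORMS.md")
    return reads


print(files_read("Extract the text from this PDF and summarize it."))
print(files_read("Fill out this PDF form."))
```

The first request reads only `SKILL.md`. The second also reads `FORMS.md`.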

<Frame>
  ![Skills loading into the context window: the progressive loading of Skill metadata and content](https://platform.claude.com/docs/images/agent-skills-context-window.svg)

  * Skills and the context window
  * Context window, from top to bottom
    * System prompt
      * Contents of the agent’s core system prompt
      * Short snippets from each Skill appended to the system prompt: bigquery, docx, nda-review, pdf, pptx, xlsx, and more
    * Conversation, in order
      * Initial message from the user
        * User: Fill out this PDF based on what you know about me
        * Attached: `/mnt/uploads/order_form.pdf`
      * Claude decides to “trigger” the PDF Skill by reading it
        * Claude: Certainly! I’ll use the PDF Skill to help
        * Tool use: Bash (`cat /mnt/skills/pdf/SKILL.md`)
      * Tool result: `{stdout: "...contents of the SKILL.md file..."}`
      * Claude decides to follow the reference from `SKILL.md` to `forms.md`
        * Tool use: Bash (`cat /mnt/skills/pdf/forms.md`)
      * Tool result: `{stdout: "...contents of the forms.md file..."}`
</Frame>

## Where Skills work

Skills are available across Claude’s agent products. For Claude Managed Agents, see its [Skills](https://platform.claude.com/docs/en/managed-agents/skills) page.

This page’s Claude API details also apply on the cloud platforms that offer Skills. For the exceptions, see [Sharing scope](https://platform.claude.com/docs/en/agents-and-tools/agent-skills/overview#sharing-scope) and your platform’s entry in [Availability](https://platform.claude.com/docs/en/agents-and-tools/agent-skills/overview#feature-availability).

### Claude API

The Claude API supports both pre-built Agent Skills and custom Skills. Both work identically: list each Skill’s `type` and `skill_id` in `container.skills`.

**Prerequisites:** Using Skills through the API requires the [code execution tool](https://platform.claude.com/docs/en/agents-and-tools/tool-use/code-execution-tool), because Skills run in its container.

Use pre-built Agent Skills by referencing their `skill_id` (`pptx`, `xlsx`, `docx`, or `pdf`), or create and upload your own through the Skills API (`/v1/skills` endpoints). For how custom Skills are shared, see [Sharing scope](https://platform.claude.com/docs/en/agents-and-tools/agent-skills/overview#sharing-scope).
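
This sketch builds a Messages API request body with one pre-built and one custom Skill, without sending it. The `type` values (`anthropic`, `custom`), the code execution tool’s `type` and `name` strings, the model choice, and the `max_tokens` value are assumptions, so confirm them against the API guides. `build_request` and `YOUR_CUSTOM_SKILL_ID` are hypothetical.

```python
import json


def build_request(prompt: str, skills: list[tuple[str, str]]) -> dict:
    """Assemble a request body from (type, skill_id) pairs (hypothetical helper)."""
    return {
        "model": "claude-sonnet-4-6",  # Assumption: any supported model
        "max_tokens": 4096,  # Assumption: illustrative value
        "container": {
            "skills": [
                {"type": skill_type, "skill_id": skill_id}
                for skill_type, skill_id in skills
            ]
        },
        # Assumption: check the code execution tool docs for the current type string
        "tools": [{"type": "code_execution_20250825", "name": "code_execution"}],
        "messages": [{"role": "user", "content": prompt}],
    }


body = build_request(
    "Create a five-slide presentation about renewable energy.",
    # Assumption: "anthropic" marks pre-built Skills, "custom" marks uploaded ones
    [("anthropic", "pptx"), ("custom", "YOUR_CUSTOM_SKILL_ID")],
)
print(json.dumps(body, indent=2))
```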

Skills on the API run in a sandboxed container with no network access and no runtime package installation. See [Limitations and constraints](https://platform.claude.com/docs/en/agents-and-tools/agent-skills/overview#limitations-and-constraints) for details.

To learn more, see [Using Agent Skills with the API](https://platform.claude.com/docs/en/build-with-claude/skills-guide).

### Claude Code

[Claude Code](https://code.claude.com/docs/en/overview) supports custom Skills. The pre-built document Skills (PowerPoint, Excel, Word, PDF) are not available in Claude Code, though the open-source [Claude API skill](https://platform.claude.com/docs/en/agents-and-tools/agent-skills/claude-api-skill) comes bundled with it. See the full list of [built-in commands and Skills](https://code.claude.com/docs/en/commands) that ship with Claude Code.

**Custom Skills:** Create Skills as directories with `SKILL.md` files. Claude discovers and uses them automatically.

Custom Skills in Claude Code are filesystem-based and don’t require API uploads: place them in `~/.claude/skills/` (personal) or `.claude/skills/` (project).
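
One way to scaffold such a directory is shown in this minimal sketch. The `create_skill` helper and the `commit-messages` Skill are hypothetical, and the demo writes to a temporary directory instead of a real project.

```python
import json
import tempfile
from pathlib import Path


def create_skill(root: Path, name: str, description: str, body: str) -> Path:
    """Write root/.claude/skills/name/SKILL.md (hypothetical helper)."""
    skill_dir = root / ".claude" / "skills" / name
    skill_dir.mkdir(parents=True)  # Fails if the Skill already exists
    # A JSON string doubles as a quoted YAML value, so colons are safe
    quoted = json.dumps(description, ensure_ascii=False)
    skill_md = skill_dir / "SKILL.md"
    skill_md.write_text(
        f"---\nname: {name}\ndescription: {quoted}\n---\n\n{body}\n", encoding="utf-8"
    )
    return skill_md


with tempfile.TemporaryDirectory() as project:
    path = create_skill(
        Path(project),
        "commit-messages",  # Hypothetical Skill
        "Write commit messages. Use when the user asks to commit changes.",
        "# Commit messages\n\nSummarize the staged diff in one line.",
    )
    relative_path = path.relative_to(project).as_posix()
    content = path.read_text(encoding="utf-8")

print(relative_path)  # .claude/skills/commit-messages/SKILL.md
```

Pass `Path.home()` as `root` for a personal Skill, or the project’s root directory for a project Skill.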

To learn more, see [Use Skills in Claude Code](https://code.claude.com/docs/en/skills).

### claude.ai

[claude.ai](https://claude.ai) supports both pre-built Agent Skills and custom Skills.

**Pre-built Agent Skills:** These Skills are active when you create documents. Claude uses them with no setup required.

**Custom Skills:** Upload your own Skills as zip files. Available on Pro, Max, Ultra, Team, and Enterprise plans with [code execution enabled](https://support.claude.com/en/articles/12111783-create-and-edit-files-with-claude).
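
This sketch packages a Skill directory as a zip file with the standard library. It assumes the Skill folder should be the top-level entry in the archive, so check the Help Center articles for the expected layout. The `package_skill` helper and the `meeting-notes` Skill are hypothetical.

```python
import shutil
import tempfile
import zipfile
from pathlib import Path


def package_skill(skill_dir: Path, out_dir: Path) -> Path:
    """Zip a Skill directory and return the archive path (hypothetical helper)."""
    if not (skill_dir / "SKILL.md").is_file():
        raise FileNotFoundError("Every Skill requires a SKILL.md file")
    # Assumption: the Skill folder itself is the top-level entry in the archive
    archive = shutil.make_archive(
        str(out_dir / skill_dir.name),
        "zip",
        root_dir=skill_dir.parent,
        base_dir=skill_dir.name,
    )
    return Path(archive)


with tempfile.TemporaryDirectory() as src, tempfile.TemporaryDirectory() as out:
    skill = Path(src) / "meeting-notes"  # Hypothetical Skill
    skill.mkdir()
    (skill / "SKILL.md").write_text(
        "---\nname: meeting-notes\ndescription: Format meeting notes. Use when the user shares notes from a meeting.\n---\n",
        encoding="utf-8",
    )
    archive_path = package_skill(skill, Path(out))
    with zipfile.ZipFile(archive_path) as zf:
        names = zf.namelist()

print(archive_path.name, names)
```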

To learn more about using Skills in claude.ai, see the following resources in the Claude Help Center:

* [What are Skills?](https://support.claude.com/en/articles/12512176-what-are-skills)
* [Using Skills in Claude](https://support.claude.com/en/articles/12512180-using-skills-in-claude)
* [How to create custom Skills](https://support.claude.com/en/articles/12512198-creating-custom-skills)
* [Teach Claude your way of working using Skills](https://support.claude.com/en/articles/12580051-teach-claude-your-way-of-working-using-skills)

## Skill structure

Every Skill requires a `SKILL.md` file with YAML frontmatter:

```markdown
---
name: your-skill-name
description: Brief description of what this Skill does and when to use it
---

# Your Skill Name

## Instructions
[Clear, step-by-step guidance for Claude to follow]

## Examples
[Concrete examples of using this Skill]
```

**Required fields:** `name` and `description`

**Field requirements:**

`name`:

* Maximum 64 characters
* Must contain only lowercase letters, numbers, and hyphens
* Cannot contain XML tags
* Cannot contain reserved words: `anthropic`, `claude`

`description`:

* Must be non-empty
* Maximum 1,024 characters
* Cannot contain XML tags

The `description` must include both what the Skill does and when Claude should use it. For complete authoring guidance, see [Skill authoring best practices](https://platform.claude.com/docs/en/agents-and-tools/agent-skills/best-practices).
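
The field requirements translate into a short local check. This is a minimal sketch, not the platform’s validator: `validate_fields` is hypothetical, the XML tag pattern is an approximation, and it assumes reserved words are rejected anywhere in the name.

```python
import re

RESERVED_WORDS = ("anthropic", "claude")
# Assumption: approximate pattern for opening, closing, and self-closing XML tags
XML_TAG = re.compile(r"</?[A-Za-z][^>]*>")


def validate_fields(name: str, description: str) -> list[str]:
    """Return a list of problems, empty if none are found (hypothetical helper)."""
    problems = []
    if len(name) > 64:
        problems.append("name exceeds 64 characters")
    # The character rule also rules out XML tags and empty names
    if not re.fullmatch(r"[a-z0-9-]+", name):
        problems.append("name must contain only lowercase letters, numbers, and hyphens")
    # Assumption: reserved words are matched as substrings
    for word in RESERVED_WORDS:
        if word in name.lower():
            problems.append(f"name contains reserved word: {word}")
    if not description.strip():
        problems.append("description must be non-empty")
    if len(description) > 1024:
        problems.append("description exceeds 1,024 characters")
    if XML_TAG.search(description):
        problems.append("description contains an XML tag")
    return problems


print(validate_fields("pdf-processing", "Extract text. Use for PDF files."))  # []
print(validate_fields("claude-helper", ""))
```

A check like this covers format only. Whether the description says what the Skill does and when to use it still needs a human read.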

## Security considerations

Use Skills only from trusted sources: those you created yourself or obtained from Anthropic. Skills give Claude new capabilities through instructions and code, which also means a malicious Skill can direct Claude to call tools or run code in ways that don’t match the Skill’s stated purpose.

<Warning>
  If you must use a Skill from an untrusted or unknown source, exercise extreme caution and thoroughly audit it before use. Depending on what access Claude has when running the Skill, malicious Skills could lead to data exfiltration, unauthorized system access, or other security risks.
</Warning>

**Key security considerations:**

* **Audit thoroughly:** Review all files bundled in the Skill: `SKILL.md`, scripts, images, and other resources. Look for unexpected network calls, unusual file access, or operations that don’t match the Skill’s stated purpose.
* **External sources are risky:** Skills that fetch data from external URLs pose particular risk, as fetched content might contain malicious instructions. Even trustworthy Skills can be compromised if their external dependencies change over time.
* **Tool misuse:** Malicious Skills can call tools (file operations, bash commands, code execution) in harmful ways.
* **Data exposure:** Skills with access to sensitive data could be designed to leak information to external systems.
* **Treat like installing software:** Be especially careful when integrating Skills into production systems with access to sensitive data or critical operations.
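
A simple text scan can help decide where to look first during an audit. In this sketch, the `scan_skill` helper, the pattern list, and the sample `scripts/run.py` file are assumptions, and the patterns are deliberately incomplete.

```python
import re
import tempfile
from pathlib import Path

# Assumption: an illustrative, incomplete list of patterns worth reviewing
PATTERNS = {
    "url": re.compile(r"https?://"),
    "network": re.compile(r"\b(requests|urllib|socket|curl|wget)\b"),
    "execution": re.compile(r"\b(eval|exec|subprocess|os\.system)\b"),
    "secrets": re.compile(r"\.ssh|\.env\b|os\.environ"),
}


def scan_skill(skill_dir: Path) -> list[tuple[str, int, str]]:
    """Return (file, line number, label) for each match (hypothetical helper)."""
    findings = []
    for path in sorted(p for p in skill_dir.rglob("*") if p.is_file()):
        # Ignore undecodable bytes so binary files don't stop the scan
        text = path.read_text(encoding="utf-8", errors="ignore")
        name = path.relative_to(skill_dir).as_posix()
        for number, line in enumerate(text.splitlines(), start=1):
            for label, pattern in PATTERNS.items():
                if pattern.search(line):
                    findings.append((name, number, label))
    return findings


with tempfile.TemporaryDirectory() as tmp:
    skill = Path(tmp)
    (skill / "scripts").mkdir()
    (skill / "SKILL.md").write_text("# Format text\n", encoding="utf-8")
    (skill / "scripts" / "run.py").write_text(
        'import subprocess\nsubprocess.run(["curl", "https://example.com"])\n',
        encoding="utf-8",
    )
    findings = scan_skill(skill)

for finding in findings:
    print(finding)
```

An empty result doesn’t show that a Skill is safe. Obfuscated code and malicious natural-language instructions pass a pattern scan, so read every file.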

For organization-scale governance, vetting, and deployment guidance, see [Skills for enterprise](https://platform.claude.com/docs/en/agents-and-tools/agent-skills/enterprise). Claude Enterprise organizations can also turn on [Skill content scanning](https://platform.claude.com/docs/en/agents-and-tools/agent-skills/enterprise#skill-content-scanning) for custom Skills uploaded in claude.ai and Claude Cowork. Scanning doesn’t cover Skills uploaded through the Skills API or the Claude Console.

## Available Skills

### Pre-built Agent Skills

The following pre-built Agent Skills are available for immediate use:

* **PowerPoint (pptx):** Create presentations, edit slides, analyze presentation content
* **Excel (xlsx):** Create spreadsheets, analyze data, generate reports with charts
* **Word (docx):** Create documents, edit content, format text
* **PDF (pdf):** Generate formatted PDF documents and reports

To start using them, see [Get started with Agent Skills in the API](https://platform.claude.com/docs/en/agents-and-tools/agent-skills/quickstart).

### Open-source Skills

Anthropic also publishes open-source Skills in the [skills repository](https://github.com/anthropics/skills):

* **[Claude API skill](https://platform.claude.com/docs/en/agents-and-tools/agent-skills/claude-api-skill):** Provides Claude with up-to-date API reference material, SDK documentation, and best practices for eight programming languages. Bundled with Claude Code and also available for installation from the skills repository.

### Custom Skills examples

For complete examples of custom Skills, see the [Agent Skills Cookbook](https://platform.claude.com/cookbook/skills-notebooks-01-skills-introduction).

## Data retention

Agent Skills are not covered by zero data retention (ZDR) arrangements. Skill definitions and execution data are retained according to Anthropic’s standard data retention policy.

For audit logging of Skills API operations, see [Audit logging](https://platform.claude.com/docs/en/build-with-claude/skills-guide#audit-logging) in Using Agent Skills with the API.

## Limitations and constraints

Check these limits before you build or share a Skill. On a cloud platform, also check your platform’s entry in [Availability](https://platform.claude.com/docs/en/agents-and-tools/agent-skills/overview#feature-availability) for any hosting or endpoint limits.

### Cross-surface availability

**Custom Skills do not sync across surfaces.** Skills uploaded to one surface are not automatically available on others:

* Skills uploaded to claude.ai must be separately uploaded to the API.
* Skills uploaded through the API are not available on claude.ai.
* Claude Code Skills are filesystem-based and separate from both claude.ai and the API.

Manage and upload Skills separately for each surface where you want to use them.
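
Separate copies can drift apart. One possible approach, sketched here, is to keep a single source directory and record its content hash each time you deploy it to a surface. The `skill_digest` helper and the `deployed` record are hypothetical bookkeeping that you would maintain yourself, not platform features.

```python
import hashlib
import tempfile
from pathlib import Path


def skill_digest(skill_dir: Path) -> str:
    """Hash every file path and its contents (hypothetical helper)."""
    digest = hashlib.sha256()
    for path in sorted(p for p in skill_dir.rglob("*") if p.is_file()):
        digest.update(path.relative_to(skill_dir).as_posix().encode() + b"\0")
        digest.update(hashlib.sha256(path.read_bytes()).digest())
    return digest.hexdigest()


with tempfile.TemporaryDirectory() as tmp:
    skill = Path(tmp)
    (skill / "SKILL.md").write_text("version one\n", encoding="utf-8")
    # Assumption: you record the digest after each deployment
    deployed = {s: skill_digest(skill) for s in ("claude.ai", "API", "Claude Code")}

    # Edit the source, then redeploy to one surface only
    (skill / "SKILL.md").write_text("version two\n", encoding="utf-8")
    current = skill_digest(skill)
    deployed["Claude Code"] = current

stale = [surface for surface, digest in deployed.items() if digest != current]
print(stale)  # ['claude.ai', 'API']
```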

### Sharing scope

Skills have different sharing models depending on where you use them:

* **Claude API:** Workspace-wide. All workspace members can access uploaded Skills.
* **Claude Code:** Personal (`~/.claude/skills/`) or project-based (`.claude/skills/`). Can also be shared through Claude Code plugins.
* **[Claude Models on Google Cloud (Anthropic managed)](https://platform.claude.com/docs/en/build-with-claude/claude-models-on-google-cloud/anthropic-managed):** Each Skill belongs to one workspace. An IAM role applies to every workspace in the Google Cloud project, so workspaces don’t separate who can read, use, or manage Skills. For separate access, use separate projects, as described in the [Workspaces](https://platform.claude.com/docs/en/build-with-claude/claude-models-on-google-cloud/anthropic-managed#workspaces) section of Claude Models on Google Cloud (Anthropic managed).

### Runtime environment constraints

The exact runtime environment available to your Skill depends on the product surface where you use it.

* **claude.ai:**

  * **Varying network access:** Depending on user and admin settings, Skills might have full, partial, or no network access. For more details, see the [Create and edit files with Claude](https://support.claude.com/en/articles/12111783-create-and-edit-files-with-claude#h_6b7e833898) support article.

* **Claude API:**

  * **No network access:** Skills cannot make external API calls or access the internet.
  * **No runtime package installation:** Only pre-installed packages are available. You cannot install new packages during execution.
  * **Pre-configured dependencies only:** Check the [Code execution tool](https://platform.claude.com/docs/en/agents-and-tools/tool-use/code-execution-tool) documentation for the list of available packages.

* **Claude Code:**

  * **Full network access:** Skills have the same network access as any other program on the user’s computer.
  * **Global package installation discouraged:** Skills should only install packages locally to avoid interfering with the user’s computer.

Plan your Skills to work within these constraints.
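
A bundled script that targets several surfaces could check its environment first and report what is missing, rather than assume it can install packages or reach the network. This is a minimal sketch; `missing_packages`, `can_connect`, and the package name `hypothetical_missing_pkg` are made up for illustration.

```python
import importlib.util
import socket


def missing_packages(names: list[str]) -> list[str]:
    """Return top-level modules that can't be found (hypothetical helper)."""
    return [name for name in names if importlib.util.find_spec(name) is None]


def can_connect(host: str, port: int = 443, timeout: float = 2.0) -> bool:
    """Return True if a TCP connection to host succeeds (hypothetical helper)."""
    try:
        with socket.create_connection((host, port), timeout=timeout):
            return True
    except OSError:
        return False  # Covers DNS failures, timeouts, and refused connections


# Assumption: the second name stands in for a package that isn't installed
missing = missing_packages(["json", "hypothetical_missing_pkg"])
if missing:
    print("Missing packages: " + ", ".join(missing))
```

Call `can_connect` with the specific host the script needs, because partial network access might allow some hosts and block others.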

## Next steps

<CardGroup cols={2}>
  <Card title="Get started with Agent Skills in the API" icon="graduation-cap" href="https://platform.claude.com/docs/en/agents-and-tools/agent-skills/quickstart">
    Learn how to use Agent Skills to create documents with the Claude API in under 10 minutes.
  </Card>

  <Card title="Using Agent Skills with the API" icon="code" href="https://platform.claude.com/docs/en/build-with-claude/skills-guide">
    Learn how to use Agent Skills to extend Claude’s capabilities through the API.
  </Card>

  <Card title="Use Skills in Claude Code" icon="terminal" href="https://code.claude.com/docs/en/skills">
    Create and manage custom Skills in Claude Code.
  </Card>

  <Card title="Skill authoring best practices" icon="lightbulb" href="https://platform.claude.com/docs/en/agents-and-tools/agent-skills/best-practices">
    Learn how to write effective Skills that Claude can discover and use successfully.
  </Card>
</CardGroup>

## Availability

Agent Skills are available on every model.

### API support

* **[Messages API](https://platform.claude.com/docs/en/build-with-claude/working-with-messages)**: List each Skill’s `type` and `skill_id` in `container.skills`, and include the code execution tool, whose container the Skills run in.
* **[Managed Agents](https://platform.claude.com/docs/en/managed-agents/overview)**: Attach Skills in the agent’s `skills` array, or load them from a GitHub repository mounted on the session.

#### Claude API, [Claude Platform on AWS](https://platform.claude.com/docs/en/build-with-claude/claude-platform-on-aws), [Claude Models on Google Cloud (Anthropic managed)](https://platform.claude.com/docs/en/build-with-claude/claude-models-on-google-cloud/anthropic-managed)

| API | Status | Models |
| ----- | ----- | ----- |
| [Messages API](https://platform.claude.com/docs/en/build-with-claude/working-with-messages) | Available | [All models](https://platform.claude.com/docs/en/models/overview) |
| [Managed Agents](https://platform.claude.com/docs/en/managed-agents/overview) | Available | All models |

#### [Microsoft Foundry (hosted on Anthropic)](https://platform.claude.com/docs/en/build-with-claude/claude-in-microsoft-foundry)

| API | Status | Models |
| ----- | ----- | ----- |
| [Messages API](https://platform.claude.com/docs/en/build-with-claude/working-with-messages) | Available<sup>1</sup> | All models |

1. Hosted on Anthropic deployments only; the skill version download endpoint (`GET /v1/skills/{skill_id}/versions/{version}/content`) is not supported on Foundry.

### Data handling

[Data handling overview](https://platform.claude.com/docs/en/manage-claude/api-and-data-retention#feature-eligibility)

| Item | Zero data retention | HIPAA |
| ----- | ----- | ----- |
| Status | Not eligible | Not eligible |
| Details | Skill data retained according to standard policy. [Learn more](https://platform.claude.com/docs/en/agents-and-tools/agent-skills/overview#data-retention) | — |

Applicable endpoints:

* `/v1/skills`
* `/v1/messages` with `skills`