---
title: Get started with Agent Skills in the API
url: https://platform.claude.com/docs/en/agents-and-tools/agent-skills/quickstart
description: Learn how to use Agent Skills to create documents with the Claude API in under 10 minutes.
---

This tutorial shows you how to use Agent Skills to create a PowerPoint presentation. You’ll learn how to list and enable Skills, make a request, and download the generated file.

## Before you begin

You need a [client SDK](https://platform.claude.com/docs/en/cli-sdks-libraries/overview) for your language, or `curl` and `jq`, and basic familiarity with making API requests.

<Steps continues>
  <Step title="Create a Claude Console account">
    [Sign up](https://platform.claude.com/) for a Claude Console account, or sign in to the one you have.
  </Step>

  <Step title="Choose how to authenticate">
    Signing in with the CLI is recommended for local development.

    For code that runs in CI or on a server with an identity provider, set up [Workload Identity Federation](https://platform.claude.com/docs/en/manage-claude/workload-identity-federation) instead. For other ways to authenticate, see [Authentication](https://platform.claude.com/docs/en/manage-claude/authentication).

    Follow the steps for one of the following options.
  </Step>
</Steps>

**CLI**

<Steps continued>
  <Step title="Install the CLI" stepNumber={3}>
    <Tabs noDeepLinks>
      <Tab title="curl (macOS, Linux, WSL)">
        ```bash
        curl -fsSL https://platform.claude.com/install/ant.sh | sh
        ```
      </Tab>

      <Tab title="Homebrew (macOS)">
        ```bash
        brew install anthropics/tap/ant
        ```
      </Tab>

      <Tab title="go install">
        You can also install the CLI from source with `go install`, which requires Go 1.26.11 or later.

        ```bash
        go install github.com/anthropics/anthropic-cli/v2/cmd/ant@latest
        ```

        `go install` places the binary in `$(go env GOPATH)/bin`. Add that directory to your `PATH` if it isn’t already there:

        ```bash
        export PATH="$PATH:$(go env GOPATH)/bin"
        ```
      </Tab>
    </Tabs>

    On Windows, you can install the CLI inside [Windows Subsystem for Linux (WSL)](https://learn.microsoft.com/windows/wsl/install) with the curl command. If you sign in with the CLI inside WSL, also run your code there so that it finds your sign-in.
  </Step>

  <Step title="Sign in" stepNumber={4}>
    ```bash CLI
    ant auth login
    ```

    Your browser opens. The first time you sign in, select an organization if you belong to more than one, and then a workspace.

    After you sign in, the SDK and the CLI use your credentials automatically unless `ANTHROPIC_API_KEY` is set (see [Which credential is used](https://platform.claude.com/docs/en/manage-claude/authentication#which-credential-is-used)).
  </Step>
</Steps>
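
It’s easy to miss that an exported key takes priority over your sign-in. The following minimal sketch reports which of the two should apply, using only the rule stated in the sign-in step. The `credential_source` helper is hypothetical, and the SDK’s full lookup order may include other sources.

```python
import os
from typing import Mapping


def credential_source(env: Mapping[str, str]) -> str:
    """Hypothetical helper: name the credential expected to apply."""
    if "ANTHROPIC_API_KEY" in env:
        return "api_key"
    return "cli_sign_in"


print(f"Expected credential: {credential_source(os.environ)}")
```

If this reports `api_key` and you want to use your sign-in, run `unset ANTHROPIC_API_KEY` in your shell.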

**API key**

<Steps continued>
  <Step title="Create an API key" stepNumber={3}>
    Create an API key by following the steps in [Get your Claude API key](https://platform.claude.com/docs/en/get-api-key#create-an-api-key).
  </Step>

  <Step title="Set the environment variable" stepNumber={4}>
    Set the key as an environment variable for your current shell session:

    ```bash
    export ANTHROPIC_API_KEY="sk-ant-..."
    ```

    The SDK and the CLI read `ANTHROPIC_API_KEY` automatically. To set it for every new shell or on Windows, see [API key](https://platform.claude.com/docs/en/cli-sdks-libraries/cli/authentication#api-key) on the CLI authentication options page.
  </Step>
</Steps>
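
If you make raw HTTP requests instead of using an SDK, you attach the credential yourself. This sketch mirrors the headers in this page’s cURL examples: an API key goes in `x-api-key`, and a CLI access token goes in `Authorization`. The `auth_headers` helper and its parameters are hypothetical.

```python
from typing import Dict, Optional


def auth_headers(
    api_key: Optional[str] = None, access_token: Optional[str] = None
) -> Dict[str, str]:
    """Hypothetical helper: build the headers the cURL examples send."""
    headers = {"anthropic-version": "2026-10-21"}
    if api_key:
        # The API key wins when both are given, matching the rule for the SDK.
        headers["x-api-key"] = api_key
    elif access_token:
        headers["Authorization"] = f"Bearer {access_token}"
    else:
        raise ValueError("Provide an API key or an access token")
    return headers


# Print only the header names so that the secret never reaches a log.
print(sorted(auth_headers(api_key="sk-ant-...")))
```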

To run the CLI examples with an API key, also install the CLI:

<Tabs noDeepLinks>
  <Tab title="curl (macOS, Linux, WSL)">
    ```bash
    curl -fsSL https://platform.claude.com/install/ant.sh | sh
    ```
  </Tab>

  <Tab title="Homebrew (macOS)">
    ```bash
    brew install anthropics/tap/ant
    ```
  </Tab>

  <Tab title="go install">
    You can also install the CLI from source with `go install`, which requires Go 1.26.11 or later.

    ```bash
    go install github.com/anthropics/anthropic-cli/v2/cmd/ant@latest
    ```

    `go install` places the binary in `$(go env GOPATH)/bin`. Add that directory to your `PATH` if it isn’t already there:

    ```bash
    export PATH="$PATH:$(go env GOPATH)/bin"
    ```
  </Tab>
</Tabs>

On Windows, you can install the CLI inside [Windows Subsystem for Linux (WSL)](https://learn.microsoft.com/windows/wsl/install) with the curl command. If you sign in with the CLI inside WSL, also run your code there so that it finds your sign-in.

## Agent Skills overview

Pre-built Agent Skills extend Claude’s capabilities with specialized expertise for tasks such as creating documents, analyzing data, and processing files. Anthropic provides the following pre-built Agent Skills in the API:

* **PowerPoint (pptx):** Create and edit presentations
* **Excel (xlsx):** Create and analyze spreadsheets
* **Word (docx):** Create and edit documents
* **PDF (pdf):** Generate PDF documents
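
Each Skill ID in parentheses matches the extension of the file type that the Skill works with. One way to use that, sketched below, is to derive which Skill to enable from the file name you want. The `skill_for` helper and the sample file name are hypothetical.

```python
from pathlib import PurePath

# The four pre-built Skill IDs listed on this page.
PREBUILT_SKILLS = {"pptx", "xlsx", "docx", "pdf"}


def skill_for(filename: str) -> str:
    """Hypothetical helper: map a target file name to a pre-built Skill ID."""
    skill_id = PurePath(filename).suffix.lstrip(".").lower()
    if skill_id not in PREBUILT_SKILLS:
        raise ValueError(f"No pre-built Skill for {filename!r}")
    return skill_id


print(skill_for("quarterly_sales.XLSX"))  # xlsx
```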

<Note>
  To build custom Skills with domain-specific expertise, see the examples in the [Agent Skills Cookbook](https://platform.claude.com/cookbook/skills-notebooks-01-skills-introduction).
</Note>

## Step 1: List available Skills

First, use the Skills API to list all Anthropic-managed Skills. The SDK examples in Steps 1 through 3 are excerpts from one continuous script, so each step reuses the client and variables from the steps before it. Put any imports and client setup at the top:

<CodeGroup>
  **CLI sign-in**

  ```bash cURL
  # List Anthropic-managed Skills
  curl --fail-with-body -sS "https://api.anthropic.com/v1/skills?source=anthropic" \
    -H "Authorization: Bearer $(ant auth print-credentials --access-token)" \
    -H "anthropic-version: 2026-10-21"
  ```

  **API key**

  ```bash cURL
  # List Anthropic-managed Skills
  curl --fail-with-body -sS "https://api.anthropic.com/v1/skills?source=anthropic" \
    -H "x-api-key: $ANTHROPIC_API_KEY" \
    -H "anthropic-version: 2026-10-21"
  ```

  ```bash CLI
  # List Anthropic-managed Skills
  ant skills list --source anthropic
  ```

  ```python Python
  import anthropic

  client = anthropic.Anthropic()

  # List Anthropic-managed Skills
  skills = client.skills.list(source="anthropic")

  for skill in skills.data:
      print(f"{skill.id}: {skill.display_name}")
  ```

  ```typescript TypeScript
  import Anthropic from "@anthropic-ai/sdk";

  const client = new Anthropic();

  // List Anthropic-managed Skills
  const skills = await client.skills.list({ source: "anthropic" });

  for (const skill of skills.data) {
    console.log(`${skill.id}: ${skill.display_name}`);
  }
  ```

  ```csharp C#
  // List Anthropic-managed Skills
  var skills = await client.Skills.List(new SkillListParams { Source = "anthropic" });

  foreach (var skill in skills.Items)
  {
      Console.WriteLine($"{skill.ID}: {skill.DisplayName}");
  }
  ```

  ```go Go
  // List Anthropic-managed Skills
  skills, err := client.Skills.List(ctx, anthropic.SkillListParams{
  	Source: anthropic.String("anthropic"),
  })
  if err != nil {
  	panic(err)
  }

  for _, skill := range skills.Data {
  	fmt.Printf("%s: %s\n", skill.ID, skill.DisplayName)
  }
  ```

  ```java Java
  // List Anthropic-managed Skills
  SkillListPage skills = client.skills().list(
      SkillListParams.builder()
          .source("anthropic")
          .build()
  );

  for (Skill skill : skills.data()) {
      IO.println(skill.id() + ": " + skill.displayName());
  }
  ```

  ```php PHP
  // List Anthropic-managed Skills
  $skills = $client->skills->list(source: 'anthropic');

  foreach ($skills->getItems() as $skill) {
      echo "{$skill->id}: {$skill->displayName}\n";
  }
  ```

  ```ruby Ruby
  require "anthropic"

  client = Anthropic::Client.new

  # List Anthropic-managed Skills
  skills = client.skills.list(source: "anthropic")

  skills.data.each do |skill|
    puts "#{skill.id}: #{skill.display_name}"
  end
  ```

  ```rust Rust
  // List Anthropic-managed Skills
  let params = SkillListParams::new().source("anthropic");
  let mut skills = client.skills().list(params).auto_pager();
  while let Some(skill) = skills.try_next().await? {
      println!("{}: {}", skill.id, skill.display_name);
  }
  ```
</CodeGroup>

The output lists the following Skills: `pptx`, `xlsx`, `docx`, and `pdf`.
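
If your code depends on specific Skills, you can check the list before you send a message. This minimal sketch assumes that the raw JSON has a `data` array whose items carry an `id`, matching the field names in the Python example. The `missing_skills` helper and the trimmed sample payload are hypothetical.

```python
import json
from typing import Iterable, List


def missing_skills(body: str, required: Iterable[str]) -> List[str]:
    """Hypothetical helper: return required Skill IDs absent from the response."""
    # Assumption: the response has the shape {"data": [{"id": ...}, ...]}.
    available = {skill["id"] for skill in json.loads(body)["data"]}
    return sorted(set(required) - available)


# Hypothetical payload, trimmed to the only field this check reads.
sample = '{"data": [{"id": "pptx"}, {"id": "xlsx"}]}'
print(missing_skills(sample, ["pptx", "pdf"]))  # ['pdf']
```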

The Skills API returns each Skill’s metadata: its name and description. Claude loads this metadata at startup to determine which Skills are available. This is the first level of **progressive disclosure**: Claude discovers Skills without yet loading their full instructions.

## Step 2: Create a presentation

Use the PowerPoint Skill to create a presentation about renewable energy. Specify Skills using the `container` parameter in the Messages API:

<CodeGroup>
  **CLI sign-in**

  ```bash cURL
  # Create a message with the PowerPoint Skill
  response=$(
    curl --fail-with-body -sS https://api.anthropic.com/v1/messages \
      -H "content-type: application/json" \
      -H "Authorization: Bearer $(ant auth print-credentials --access-token)" \
      -H "anthropic-version: 2026-10-21" \
      -d '{
        "model": "claude-opus-5-6",
        "max_tokens": 16000,
        "container": {
          "skills": [{"type": "anthropic", "skill_id": "pptx", "version": "latest"}]
        },
        "messages": [
          {"role": "user", "content": "Create a presentation about renewable energy with 5 slides"}
        ],
        "tools": [{"type": "code_execution_20260521", "name": "code_execution"}]
      }'
  )
  ```

  **API key**

  ```bash cURL
  # Create a message with the PowerPoint Skill
  response=$(
    curl --fail-with-body -sS https://api.anthropic.com/v1/messages \
      -H "content-type: application/json" \
      -H "x-api-key: $ANTHROPIC_API_KEY" \
      -H "anthropic-version: 2026-10-21" \
      -d '{
        "model": "claude-opus-5-6",
        "max_tokens": 16000,
        "container": {
          "skills": [{"type": "anthropic", "skill_id": "pptx", "version": "latest"}]
        },
        "messages": [
          {"role": "user", "content": "Create a presentation about renewable energy with 5 slides"}
        ],
        "tools": [{"type": "code_execution_20260521", "name": "code_execution"}]
      }'
  )
  ```

  ```bash CLI
  # Create a message with the PowerPoint Skill
  response=$(ant messages create --format json <<'YAML'
  model: claude-opus-5-6
  max_tokens: 16000
  container:
    skills:
      - type: anthropic
        skill_id: pptx
        version: latest
  messages:
    - role: user
      content: Create a presentation about renewable energy with 5 slides
  tools:
    - type: code_execution_20260521
      name: code_execution
  YAML
  )
  ```

  ```python Python
  # Create a message with the PowerPoint Skill
  response = client.messages.create(
      model="claude-opus-5-6",
      max_tokens=16000,
      container={
          "skills": [{"type": "anthropic", "skill_id": "pptx", "version": "latest"}]
      },
      messages=[
          {
              "role": "user",
              "content": "Create a presentation about renewable energy with 5 slides",
          }
      ],
      tools=[{"type": "code_execution_20260521", "name": "code_execution"}],
  )

  print(f"stop_reason={response.stop_reason}, blocks={len(response.content)}")
  ```

  ```typescript TypeScript
  // Create a message with the PowerPoint Skill
  const response = await client.messages.create({
    model: "claude-opus-5-6",
    max_tokens: 16000,
    container: {
      skills: [{ type: "anthropic", skill_id: "pptx", version: "latest" }]
    },
    messages: [
      {
        role: "user",
        content: "Create a presentation about renewable energy with 5 slides"
      }
    ],
    tools: [{ type: "code_execution_20260521", name: "code_execution" }]
  });

  console.log(`stop_reason=${response.stop_reason}, blocks=${response.content.length}`);
  ```

  ```csharp C#
  // Create a message with the PowerPoint Skill
  var response = await client.Messages.Create(new MessageCreateParams
  {
      Model = Model.ClaudeOpus5_6,
      MaxTokens = 16000,
      Container = new ContainerParams
      {
          Skills =
          [
              new SkillParams
              {
                  Type = SkillParamsType.Anthropic,
                  SkillID = "pptx",
                  Version = "latest",
              },
          ],
      },
      Messages =
      [
          new UserMessageParam
          {
              Content = "Create a presentation about renewable energy with 5 slides",
          },
      ],
      Tools = [new CodeExecutionTool20260521()],
  });

  Console.WriteLine($"stop_reason={response.StopReason?.Raw()}, blocks={response.Content.Count}");
  ```

  ```go Go
  // Create a message with the PowerPoint Skill
  response, err := client.Messages.New(ctx, anthropic.MessageNewParams{
  	Model:     anthropic.ModelClaudeOpus5_6,
  	MaxTokens: 16000,
  	Container: anthropic.MessageCreateParamsContainerUnion{
  		OfContainers: &anthropic.ContainerParams{
  			Skills: []anthropic.SkillParams{
  				{
  					Type:    anthropic.SkillParamsTypeAnthropic,
  					SkillID: "pptx",
  					Version: anthropic.String("latest"),
  				},
  			},
  		},
  	},
  	Messages: []anthropic.MessageParam{
  		anthropic.NewUserMessage(
  			anthropic.NewTextBlock("Create a presentation about renewable energy with 5 slides"),
  		),
  	},
  	Tools: []anthropic.ToolUnionParam{
  		{OfCodeExecutionTool20260521: &anthropic.CodeExecutionTool20260521Param{}},
  	},
  })
  if err != nil {
  	panic(err)
  }

  fmt.Printf("stop_reason=%s, blocks=%d\n", response.StopReason, len(response.Content))
  ```

  ```java Java
  // Create a message with the PowerPoint Skill
  Message response = client.messages().create(
      MessageCreateParams.builder()
          .model(Model.CLAUDE_OPUS_5_6)
          .maxTokens(16000)
          .container(
              ContainerParams.builder()
                  .addSkill(
                      SkillParams.builder()
                          .type(SkillParams.Type.ANTHROPIC)
                          .skillId("pptx")
                          .version("latest")
                          .build()
                  )
                  .build()
          )
          .addUserMessage("Create a presentation about renewable energy with 5 slides")
          .addTool(CodeExecutionTool20260521.builder().build())
          .build()
  );

  IO.println(
      "stop_reason=" + response.stopReason().orElse(null)
          + ", blocks=" + response.content().size()
  );
  ```

  ```php PHP
  // Create a message with the PowerPoint Skill
  $response = $client->messages->create(
      model: 'claude-opus-5-6',
      maxTokens: 16000,
      container: [
          'skills' => [['type' => 'anthropic', 'skillID' => 'pptx', 'version' => 'latest']],
      ],
      messages: [
          [
              'role' => 'user',
              'content' => 'Create a presentation about renewable energy with 5 slides',
          ],
      ],
      tools: [['type' => 'code_execution_20260521', 'name' => 'code_execution']],
  );

  printf("stop_reason=%s, blocks=%d\n", $response->stopReason, count($response->content));
  ```

  ```ruby Ruby
  # Create a message with the PowerPoint Skill
  response = client.messages.create(
    model: "claude-opus-5-6",
    max_tokens: 16_000,
    container: {
      skills: [{type: "anthropic", skill_id: "pptx", version: "latest"}]
    },
    messages: [
      {
        role: "user",
        content: "Create a presentation about renewable energy with 5 slides"
      }
    ],
    tools: [{type: "code_execution_20260521", name: "code_execution"}]
  )

  puts "stop_reason=#{response.stop_reason}, blocks=#{response.content.length}"
  ```

  ```rust Rust
  // Create a message with the PowerPoint Skill
  let container =
      ContainerParams::new().add_skill(SkillParams::anthropic("pptx").version("latest"));
  let question = MessageParam::user("Create a presentation about renewable energy with 5 slides");
  let params = MessageCreateParams::builder()
      .model(Model::ClaudeOpus5_6)
      .max_tokens(16000)
      .messages([question])
      .container(container)
      .add_tool(CodeExecutionTool20260521::new())
      .build();
  let response = client.messages().create(params).await?;

  if let Some(stop_reason) = &response.stop_reason {
      println!(
          "stop_reason={stop_reason}, blocks={}",
          response.content.len()
      );
  }
  ```
</CodeGroup>

The request includes the following parts:

* **`model`:** Selects a [model that supports the code execution tool](https://platform.claude.com/docs/en/agents-and-tools/tool-use/code-execution-tool#availability-feature-support)
* **`container.skills`:** Specifies which Skills Claude can use
* **`type: "anthropic"`:** Indicates that this is an Anthropic-managed Skill
* **`skill_id: "pptx"`:** Identifies the PowerPoint Skill
* **`version: "latest"`:** Uses the most recently published version of the Skill
* **`tools`:** Enables code execution (required for Skills)
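
Only the Skill ID and the prompt depend on the task, so you can assemble these parts in one place. The following sketch builds the same body as the Step 2 request. The `build_request` helper and its parameter names are hypothetical; the field names and values come from the examples above.

```python
import json
from typing import Any, Dict


def build_request(skill_id: str, prompt: str) -> Dict[str, Any]:
    """Hypothetical helper: assemble a Messages API body that enables one Skill."""
    return {
        "model": "claude-opus-5-6",
        "max_tokens": 16000,
        "container": {
            "skills": [{"type": "anthropic", "skill_id": skill_id, "version": "latest"}]
        },
        "messages": [{"role": "user", "content": prompt}],
        # Skills require the code execution tool, so always include it.
        "tools": [{"type": "code_execution_20260521", "name": "code_execution"}],
    }


request = build_request(
    "pptx", "Create a presentation about renewable energy with 5 slides"
)
print(json.dumps(request, indent=2))
```

Because the keys match the keyword arguments in the Python example, you should be able to send the result with `client.messages.create(**request)`.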

<Note>
  The examples use the `code_execution_20260521` tool version, and the Step 3 code parses the result types that current tool versions return. Skills also work with other [code execution tool](https://platform.claude.com/docs/en/agents-and-tools/tool-use/code-execution-tool) versions such as `code_execution_20250825`: any current code execution tool version satisfies the Skills requirement. If you use a different version, use the tool `type` listed on the code execution tool page.
</Note>
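
If you change tool versions, a local check can catch a request that enables Skills but omits code execution. This sketch assumes that every tool version’s `type` starts with `code_execution_`, as the two versions named in the note do. The `skills_requirement_met` helper is hypothetical and doesn’t confirm that a version is current.

```python
from typing import Any, Dict


def skills_requirement_met(request: Dict[str, Any]) -> bool:
    """Hypothetical helper: check that Skills come with a code execution tool."""
    if not request.get("container", {}).get("skills"):
        return True  # No Skills are enabled, so nothing is required.
    # Assumption: all code execution tool types share this prefix.
    return any(
        tool.get("type", "").startswith("code_execution_")
        for tool in request.get("tools", [])
    )


container = {"skills": [{"type": "anthropic", "skill_id": "pptx", "version": "latest"}]}
tools = [{"type": "code_execution_20250825", "name": "code_execution"}]
print(skills_requirement_met({"container": container, "tools": tools}))  # True
print(skills_requirement_met({"container": container}))  # False
```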

When you make this request, Claude automatically matches your task to the relevant Skill. Because you asked for a presentation, Claude determines the PowerPoint Skill is relevant and loads its full instructions: the second level of progressive disclosure. Then Claude runs the Skill’s code to create your presentation.
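
The two levels work much like lazy loading. The following conceptual sketch illustrates the pattern only and isn’t how Claude is implemented: a simple keyword match stands in for Claude’s judgment, and `match_skills`, `load_instructions`, and the placeholder instructions are hypothetical.

```python
from typing import List

# Level 1: short metadata for every Skill is always available.
METADATA = {
    "pptx": "Create and edit presentations",
    "xlsx": "Create and analyze spreadsheets",
}
loaded: List[str] = []  # Records which Skills had instructions loaded.


def match_skills(task: str) -> List[str]:
    """Hypothetical stand-in: match on the last word of each description."""
    words = task.lower().split()
    return [
        skill_id
        for skill_id, description in METADATA.items()
        if description.split()[-1].rstrip("s") in words
    ]


def load_instructions(skill_id: str) -> str:
    """Level 2 (hypothetical): fetch full instructions only on demand."""
    loaded.append(skill_id)
    return f"placeholder instructions for {skill_id}"


for match in match_skills("Create a presentation about renewable energy with 5 slides"):
    load_instructions(match)

print(loaded)  # ['pptx']
```

The `xlsx` instructions are never loaded because the task doesn’t match that Skill’s metadata.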

## Step 3: Download the created file

Claude creates the presentation in the code execution container and saves it as a file. The Step 2 `response` includes a reference to that file. Extract the file ID from the reference, and then download the file with the Files API. The examples save it to your system temp directory:

<CodeGroup>
  **CLI sign-in**

  ```bash cURL
  # Extract the file ID. The code execution tool runs the Skill code through
  # its Bash sub-tool, and generated files appear as bash_code_execution_output
  # items inside the bash_code_execution_tool_result block.
  file_id=$(jq -r '
    last(
      .content[]
      | select(.type == "bash_code_execution_tool_result")
      | .content
      | select(.type == "bash_code_execution_result")
      | .content[].file_id
    ) // empty
  ' <<<"$response")

  if [[ -n "$file_id" ]]; then
    # Download the file and save it
    curl --fail-with-body -sS "https://api.anthropic.com/v1/files/$file_id/content" \
      -H "Authorization: Bearer $(ant auth print-credentials --access-token)" \
      -H "anthropic-version: 2026-10-21" \
      -o "${TMPDIR:-/tmp}/renewable_energy.pptx"
  fi
  ```

  **API key**

  ```bash cURL
  # Extract the file ID. The code execution tool runs the Skill code through
  # its Bash sub-tool, and generated files appear as bash_code_execution_output
  # items inside the bash_code_execution_tool_result block.
  file_id=$(jq -r '
    last(
      .content[]
      | select(.type == "bash_code_execution_tool_result")
      | .content
      | select(.type == "bash_code_execution_result")
      | .content[].file_id
    ) // empty
  ' <<<"$response")

  if [[ -n "$file_id" ]]; then
    # Download the file and save it
    curl --fail-with-body -sS "https://api.anthropic.com/v1/files/$file_id/content" \
      -H "x-api-key: $ANTHROPIC_API_KEY" \
      -H "anthropic-version: 2026-10-21" \
      -o "${TMPDIR:-/tmp}/renewable_energy.pptx"
  fi
  ```

  ```bash CLI
  # Extract the file ID. The code execution tool runs the Skill code through
  # its Bash sub-tool, and generated files appear as bash_code_execution_output
  # items inside the bash_code_execution_tool_result block.
  file_id=$(jq -r '
    last(
      .content[]
      | select(.type == "bash_code_execution_tool_result")
      | .content
      | select(.type == "bash_code_execution_result")
      | .content[].file_id
    ) // empty
  ' <<<"$response")

  if [[ -n "$file_id" ]]; then
    # Download the file and save it
    ant files download \
      --file-id "$file_id" \
      --output "${TMPDIR:-/tmp}/renewable_energy.pptx"
  fi
  ```

  ```python Python
  import tempfile
  from pathlib import Path

  # Extract the file ID. The code execution tool runs the Skill's code through
  # its Bash sub-tool, and generated files appear as bash_code_execution_output
  # items inside the bash_code_execution_tool_result block.
  file_id = None
  for block in response.content:
      if block.type == "bash_code_execution_tool_result":
          if block.content.type == "bash_code_execution_result":
              for output in block.content.content:
                  file_id = output.file_id

  if file_id:
      # Download the file and save it
      output_path = Path(tempfile.gettempdir()) / "renewable_energy.pptx"
      file_content = client.files.download(file_id=file_id)
      file_content.write_to_file(output_path)
      print(f"Presentation saved to {output_path}")
  ```

  ```typescript TypeScript
  import fs from "node:fs/promises";
  import os from "node:os";
  import path from "node:path";

  // Extract the file ID. The code execution tool runs the Skill's code through
  // its Bash sub-tool, and generated files appear as bash_code_execution_output
  // items inside the bash_code_execution_tool_result block.
  let fileId: string | undefined;
  for (const block of response.content) {
    if (
      block.type === "bash_code_execution_tool_result" &&
      block.content.type === "bash_code_execution_result"
    ) {
      for (const output of block.content.content) {
        fileId = output.file_id;
      }
    }
  }

  if (fileId) {
    // Download the file and save it
    const outputPath = path.join(os.tmpdir(), "renewable_energy.pptx");
    const fileContent = await client.files.download(fileId);
    await fs.writeFile(outputPath, Buffer.from(await fileContent.arrayBuffer()));
    console.log(`Presentation saved to ${outputPath}`);
  }
  ```

  ```csharp C#
  // Extract the file ID. The code execution tool runs the Skill's code through
  // its Bash sub-tool, and generated files appear as bash_code_execution_output
  // items inside the bash_code_execution_tool_result block.
  string? fileId = null;
  foreach (var block in response.Content)
  {
      if (block.TryPickBashCodeExecutionToolResult(out var bashResult)
          && bashResult.Content.TryPickBashCodeExecutionResultBlock(out var bashResultBlock))
      {
          foreach (var output in bashResultBlock.Content)
          {
              fileId = output.FileID;
          }
      }
  }

  if (fileId is not null)
  {
      // Download the file and save it
      var outputPath = Path.Combine(Path.GetTempPath(), "renewable_energy.pptx");
      using var download = await client.Files.Download(fileId);
      await using var source = await download.ReadAsStream();
      await using var destination = File.Create(outputPath);
      await source.CopyToAsync(destination);
      Console.WriteLine($"Presentation saved to {outputPath}");
  }
  ```

  ```go Go
  // Extract the file ID. The code execution tool runs the Skill's code through
  // its Bash sub-tool, and generated files appear as bash_code_execution_output
  // items inside the bash_code_execution_tool_result block.
  var fileID string
  for _, block := range response.Content {
  	switch result := block.AsAny().(type) {
  	case anthropic.BashCodeExecutionToolResultBlock:
  		if result.Content.Type == "bash_code_execution_result" {
  			for _, output := range result.Content.Content {
  				fileID = output.FileID
  			}
  		}
  	}
  }

  if fileID != "" {
  	// Download the file and save it
  	outputPath := filepath.Join(os.TempDir(), "renewable_energy.pptx")
  	fileContent, err := client.Files.Download(ctx, fileID, anthropic.FileDownloadParams{})
  	if err != nil {
  		panic(err)
  	}
  	defer fileContent.Body.Close()
  	outFile, err := os.Create(outputPath)
  	if err != nil {
  		panic(err)
  	}
  	defer outFile.Close()
  	if _, err := io.Copy(outFile, fileContent.Body); err != nil {
  		panic(err)
  	}
  	fmt.Printf("Presentation saved to %s\n", outputPath)
  }
  ```

  ```java Java
  // Extract the file ID. The code execution tool runs the Skill's code through
  // its Bash sub-tool, and generated files appear as bash_code_execution_output
  // items inside the bash_code_execution_tool_result block.
  String fileId = null;
  for (ContentBlock block : response.content()) {
      if (block.isBashCodeExecutionToolResult()) {
          var content = block.asBashCodeExecutionToolResult().content();
          if (content.isBashCodeExecutionResultBlock()) {
              for (var output : content.asBashCodeExecutionResultBlock().content()) {
                  fileId = output.fileId();
              }
          }
      }
  }

  if (fileId != null) {
      // Download the file and save it
      Path outputPath = Files.createTempFile("renewable_energy", ".pptx");
      try (HttpResponse fileContent = client.files().download(fileId)) {
          Files.copy(fileContent.body(), outputPath, StandardCopyOption.REPLACE_EXISTING);
      }
      IO.println("Presentation saved to " + outputPath);
  }
  ```

  ```php PHP
  // Extract the file ID. The code execution tool runs the Skill's code through
  // its Bash sub-tool, and generated files appear as bash_code_execution_output
  // items inside the bash_code_execution_tool_result block.
  $fileId = null;
  foreach ($response->content as $block) {
      if ($block->type !== 'bash_code_execution_tool_result') {
          continue;
      }
      $resultBlock = $block->content;
      if ($resultBlock->type !== 'bash_code_execution_result') {
          continue;
      }
      foreach ($resultBlock->content as $output) {
          $fileId = $output->fileID;
      }
  }

  if ($fileId !== null) {
      // Download the file and save it
      $outputPath = sys_get_temp_dir() . '/renewable_energy.pptx';
      $fileContent = $client->files->download($fileId);
      file_put_contents($outputPath, $fileContent);
      echo "Presentation saved to {$outputPath}\n";
  }
  ```

  ```ruby Ruby
  require "tmpdir" # Provides Dir.tmpdir

  # Extract the file ID. The code execution tool runs the Skill's code through
  # its Bash sub-tool, and generated files appear as bash_code_execution_output
  # items inside the bash_code_execution_tool_result block.
  file_id = nil
  response.content.each do |block|
    next unless block.type == :bash_code_execution_tool_result

    if block.content[:type].to_s == "bash_code_execution_result"
      Array(block.content[:content]).each { |output| file_id = output[:file_id] }
    end
  end

  if file_id
    # Download the file and save it
    output_path = File.join(Dir.tmpdir, "renewable_energy.pptx")
    file_content = client.files.download(file_id)
    File.binwrite(output_path, file_content.read)
    puts "Presentation saved to #{output_path}"
  end
  ```

  ```rust Rust
  // Extract the file ID. The code execution tool runs the Skill's code through
  // its Bash sub-tool, and generated files appear as bash_code_execution_output
  // items inside the bash_code_execution_tool_result block.
  let file_id = response.content.iter().rev().find_map(|block| {
      if let ContentBlock::BashCodeExecutionToolResult(block) = block
          && let BashCodeExecutionToolResultBlockContent::Result(result) = &block.content
      {
          result.content.last().map(|output| &output.file_id)
      } else {
          None
      }
  });

  if let Some(file_id) = file_id {
      // Download the file and save it
      let output_path = std::env::temp_dir().join("renewable_energy.pptx");
      let file_content = client.files().download(file_id).await?;
      file_content.save_to(&output_path).await?;
      println!("Presentation saved to {}", output_path.display());
  }
  ```
</CodeGroup>
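
These examples keep only the last file ID in the response. If a request might produce more than one file, you can collect every ID instead. This minimal sketch walks the raw JSON with the same block types as the `jq` filter; the `all_file_ids` helper, the trimmed sample content, and its file IDs are hypothetical.

```python
from typing import Any, Dict, List


def all_file_ids(content: List[Dict[str, Any]]) -> List[str]:
    """Hypothetical helper: return each generated file ID once, in order."""
    file_ids: List[str] = []
    for block in content:
        if block["type"] != "bash_code_execution_tool_result":
            continue
        result = block["content"]
        if result["type"] != "bash_code_execution_result":
            continue
        for output in result["content"]:
            if output["file_id"] not in file_ids:
                file_ids.append(output["file_id"])
    return file_ids


# Hypothetical response content, trimmed to the fields this function reads.
sample_content = [
    {"type": "text"},
    {
        "type": "bash_code_execution_tool_result",
        "content": {
            "type": "bash_code_execution_result",
            "content": [{"file_id": "file_example_1"}, {"file_id": "file_example_2"}],
        },
    },
]
print(all_file_ids(sample_content))  # ['file_example_1', 'file_example_2']
```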

<Note>
  For complete details on working with generated files, see [Retrieve generated files](https://platform.claude.com/docs/en/agents-and-tools/tool-use/code-execution-tool#retrieve-generated-files) in the code execution tool documentation.
</Note>
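
A saved file isn’t always a presentation: with `--fail-with-body` and `-o`, `curl` writes an error response body to the output path. Because a `.pptx` file is a ZIP archive, a quick check can catch this. The `looks_like_pptx` helper is hypothetical, and it assumes that the archive stores its main part at the conventional `ppt/presentation.xml` path.

```python
import tempfile
import zipfile
from pathlib import Path


def looks_like_pptx(path: Path) -> bool:
    """Hypothetical helper: shallow check that a file is a PowerPoint package."""
    # is_zipfile returns False for missing files and for non-ZIP content.
    if not zipfile.is_zipfile(path):
        return False
    with zipfile.ZipFile(path) as archive:
        # Assumption: the main part uses the conventional location.
        return "ppt/presentation.xml" in archive.namelist()


output_path = Path(tempfile.gettempdir()) / "renewable_energy.pptx"
print(f"{output_path}: looks like pptx = {looks_like_pptx(output_path)}")
```

This check confirms only the container format, so open the file to review the slides themselves.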

## Try more examples

Try these variations, which use a different `skill_id` and prompt:

### Create a spreadsheet

<CodeGroup>
  **CLI sign-in**

  ```bash cURL
  curl --fail-with-body -sS https://api.anthropic.com/v1/messages \
    -H "content-type: application/json" \
    -H "Authorization: Bearer $(ant auth print-credentials --access-token)" \
    -H "anthropic-version: 2026-10-21" \
    -d '{
      "model": "claude-opus-5-6",
      "max_tokens": 16000,
      "container": {
        "skills": [{"type": "anthropic", "skill_id": "xlsx", "version": "latest"}]
      },
      "messages": [
        {"role": "user", "content": "Create a quarterly sales tracking spreadsheet with sample data"}
      ],
      "tools": [{"type": "code_execution_20260521", "name": "code_execution"}]
    }'
  ```

  **API key**

  ```bash cURL
  curl --fail-with-body -sS https://api.anthropic.com/v1/messages \
    -H "content-type: application/json" \
    -H "x-api-key: $ANTHROPIC_API_KEY" \
    -H "anthropic-version: 2026-10-21" \
    -d '{
      "model": "claude-opus-5-6",
      "max_tokens": 16000,
      "container": {
        "skills": [{"type": "anthropic", "skill_id": "xlsx", "version": "latest"}]
      },
      "messages": [
        {"role": "user", "content": "Create a quarterly sales tracking spreadsheet with sample data"}
      ],
      "tools": [{"type": "code_execution_20260521", "name": "code_execution"}]
    }'
  ```

  ```bash CLI
  ant messages create <<'YAML'
  model: claude-opus-5-6
  max_tokens: 16000
  container:
    skills:
      - type: anthropic
        skill_id: xlsx
        version: latest
  messages:
    - role: user
      content: Create a quarterly sales tracking spreadsheet with sample data
  tools:
    - type: code_execution_20260521
      name: code_execution
  YAML
  ```

  ```python Python
  response = client.messages.create(
      model="claude-opus-5-6",
      max_tokens=16000,
      container={
          "skills": [{"type": "anthropic", "skill_id": "xlsx", "version": "latest"}]
      },
      messages=[
          {
              "role": "user",
              "content": "Create a quarterly sales tracking spreadsheet with sample data",
          }
      ],
      tools=[{"type": "code_execution_20260521", "name": "code_execution"}],
  )
  ```

  ```typescript TypeScript
  const response = await client.messages.create({
    model: "claude-opus-5-6",
    max_tokens: 16000,
    container: {
      skills: [{ type: "anthropic", skill_id: "xlsx", version: "latest" }]
    },
    messages: [
      {
        role: "user",
        content: "Create a quarterly sales tracking spreadsheet with sample data"
      }
    ],
    tools: [{ type: "code_execution_20260521", name: "code_execution" }]
  });
  ```

  ```csharp C#
  var response = await client.Messages.Create(
      new MessageCreateParams
      {
          Model = Model.ClaudeOpus5_6,
          MaxTokens = 16000,
          Container = new ContainerParams
          {
              Skills =
              [
                  new SkillParams
                  {
                      Type = SkillParamsType.Anthropic,
                      SkillID = "xlsx",
                      Version = "latest",
                  },
              ],
          },
          Messages =
          [
              new UserMessageParam
              {
                  Content = "Create a quarterly sales tracking spreadsheet with sample data",
              },
          ],
          Tools = [new CodeExecutionTool20260521()],
      }
  );
  ```

  ```go Go
  response, err := client.Messages.New(context.Background(), anthropic.MessageNewParams{
  	Model:     anthropic.ModelClaudeOpus5_6,
  	MaxTokens: 16000,
  	Container: anthropic.MessageCreateParamsContainerUnion{
  		OfContainers: &anthropic.ContainerParams{
  			Skills: []anthropic.SkillParams{
  				{
  					Type:    anthropic.SkillParamsTypeAnthropic,
  					SkillID: "xlsx",
  					Version: anthropic.String("latest"),
  				},
  			},
  		},
  	},
  	Messages: []anthropic.MessageParam{
  		anthropic.NewUserMessage(anthropic.NewTextBlock("Create a quarterly sales tracking spreadsheet with sample data")),
  	},
  	Tools: []anthropic.ToolUnionParam{
  		{
  			OfCodeExecutionTool20260521: &anthropic.CodeExecutionTool20260521Param{},
  		},
  	},
  })
  if err != nil {
  	panic(err)
  }
  _ = response // Go rejects unused variables; replace this with your response handling
  ```

  ```java Java
  Message response = client.messages().create(
      MessageCreateParams.builder()
          .model(CLAUDE_OPUS_5_6)
          .maxTokens(16000)
          .container(
              ContainerParams.builder()
                  .addSkill(
                      SkillParams.builder()
                          .type(ANTHROPIC)
                          .skillId("xlsx")
                          .version("latest")
                          .build()
                  )
                  .build()
          )
          .addUserMessage("Create a quarterly sales tracking spreadsheet with sample data")
          .addTool(CodeExecutionTool20260521.builder().build())
          .build()
  );
  ```

  ```php PHP
  $response = $client->messages->create(
      model: 'claude-opus-5-6',
      maxTokens: 16000,
      container: [
          'skills' => [
              ['type' => 'anthropic', 'skillID' => 'xlsx', 'version' => 'latest'],
          ],
      ],
      messages: [
          [
              'role' => 'user',
              'content' => 'Create a quarterly sales tracking spreadsheet with sample data',
          ],
      ],
      tools: [['type' => 'code_execution_20260521', 'name' => 'code_execution']],
  );
  ```

  ```ruby Ruby
  response = client.messages.create(
    model: "claude-opus-5-6",
    max_tokens: 16_000,
    container: {
      skills: [{type: "anthropic", skill_id: "xlsx", version: "latest"}]
    },
    messages: [
      {
        role: "user",
        content: "Create a quarterly sales tracking spreadsheet with sample data"
      }
    ],
    tools: [{type: "code_execution_20260521", name: "code_execution"}]
  )
  ```

  ```rust Rust
  let container =
      ContainerParams::new().add_skill(SkillParams::anthropic("xlsx").version("latest"));
  let question =
      MessageParam::user("Create a quarterly sales tracking spreadsheet with sample data");
  let params = MessageCreateParams::builder()
      .model(Model::ClaudeOpus5_6)
      .max_tokens(16000)
      .messages([question])
      .container(container)
      .add_tool(CodeExecutionTool20260521::new())
      .build();
  let response = client.messages().create(params).await?;
  ```
</CodeGroup>
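
The request returns a message that refers to the spreadsheet, so your code still needs to find that reference. The following is a minimal sketch. As in Step 3, generated files appear as `bash_code_execution_output` items with a `file_id` key inside the `bash_code_execution_tool_result` block. The `collect_file_ids` helper and the `sample_response` payload are hypothetical.

```python
def collect_file_ids(payload):
    """Hypothetical helper: return each unique "file_id" string, in the order found."""
    found = []

    def walk(value):
        if isinstance(value, dict):
            for key, child in value.items():
                # Generated files are referenced by a "file_id" key.
                if key == "file_id" and isinstance(child, str):
                    if child not in found:
                        found.append(child)
                else:
                    walk(child)
        elif isinstance(value, list):
            for child in value:
                walk(child)

    walk(payload)
    return found


# Made-up payload for illustration only; not a real API response.
sample_response = {
    "content": [
        {"type": "text", "text": "Here is your spreadsheet."},
        {
            "type": "bash_code_execution_tool_result",
            "content": {
                "type": "bash_code_execution_result",
                "content": [
                    {"type": "bash_code_execution_output", "file_id": "file_example_1"}
                ],
            },
        },
    ]
}

print(collect_file_ids(sample_response))  # ['file_example_1']
```

The helper works on parsed JSON (dictionaries and lists), so convert an SDK response object to a dictionary first. Searching recursively avoids depending on exact block names, at the cost of also matching any other `file_id` in the response.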

### Create a Word document

<CodeGroup>
  **CLI sign-in**

  ```bash cURL
  curl --fail-with-body -sS https://api.anthropic.com/v1/messages \
    -H "content-type: application/json" \
    -H "Authorization: Bearer $(ant auth print-credentials --access-token)" \
    -H "anthropic-version: 2026-10-21" \
    -d '{
      "model": "claude-opus-5-6",
      "max_tokens": 16000,
      "container": {
        "skills": [{"type": "anthropic", "skill_id": "docx", "version": "latest"}]
      },
      "messages": [
        {"role": "user", "content": "Write a 2-page report on the benefits of renewable energy"}
      ],
      "tools": [{"type": "code_execution_20260521", "name": "code_execution"}]
    }'
  ```

  **API key**

  ```bash cURL
  curl --fail-with-body -sS https://api.anthropic.com/v1/messages \
    -H "content-type: application/json" \
    -H "x-api-key: $ANTHROPIC_API_KEY" \
    -H "anthropic-version: 2026-10-21" \
    -d '{
      "model": "claude-opus-5-6",
      "max_tokens": 16000,
      "container": {
        "skills": [{"type": "anthropic", "skill_id": "docx", "version": "latest"}]
      },
      "messages": [
        {"role": "user", "content": "Write a 2-page report on the benefits of renewable energy"}
      ],
      "tools": [{"type": "code_execution_20260521", "name": "code_execution"}]
    }'
  ```

  ```bash CLI
  ant messages create <<'YAML'
  model: claude-opus-5-6
  max_tokens: 16000
  container:
    skills:
      - type: anthropic
        skill_id: docx
        version: latest
  messages:
    - role: user
      content: Write a 2-page report on the benefits of renewable energy
  tools:
    - type: code_execution_20260521
      name: code_execution
  YAML
  ```

  ```python Python
  response = client.messages.create(
      model="claude-opus-5-6",
      max_tokens=16000,
      container={
          "skills": [{"type": "anthropic", "skill_id": "docx", "version": "latest"}]
      },
      messages=[
          {
              "role": "user",
              "content": "Write a 2-page report on the benefits of renewable energy",
          }
      ],
      tools=[{"type": "code_execution_20260521", "name": "code_execution"}],
  )
  ```

  ```typescript TypeScript
  const response = await client.messages.create({
    model: "claude-opus-5-6",
    max_tokens: 16000,
    container: {
      skills: [{ type: "anthropic", skill_id: "docx", version: "latest" }]
    },
    messages: [
      {
        role: "user",
        content: "Write a 2-page report on the benefits of renewable energy"
      }
    ],
    tools: [{ type: "code_execution_20260521", name: "code_execution" }]
  });
  ```

  ```csharp C#
  var response = await client.Messages.Create(
      new MessageCreateParams
      {
          Model = Model.ClaudeOpus5_6,
          MaxTokens = 16000,
          Container = new ContainerParams
          {
              Skills =
              [
                  new SkillParams
                  {
                      Type = SkillParamsType.Anthropic,
                      SkillID = "docx",
                      Version = "latest",
                  },
              ],
          },
          Messages =
          [
              new UserMessageParam
              {
                  Content = "Write a 2-page report on the benefits of renewable energy",
              },
          ],
          Tools = [new CodeExecutionTool20260521()],
      }
  );
  ```

  ```go Go
  response, err := client.Messages.New(context.Background(), anthropic.MessageNewParams{
  	Model:     anthropic.ModelClaudeOpus5_6,
  	MaxTokens: 16000,
  	Container: anthropic.MessageCreateParamsContainerUnion{
  		OfContainers: &anthropic.ContainerParams{
  			Skills: []anthropic.SkillParams{
  				{
  					Type:    anthropic.SkillParamsTypeAnthropic,
  					SkillID: "docx",
  					Version: anthropic.String("latest"),
  				},
  			},
  		},
  	},
  	Messages: []anthropic.MessageParam{
  		anthropic.NewUserMessage(anthropic.NewTextBlock("Write a 2-page report on the benefits of renewable energy")),
  	},
  	Tools: []anthropic.ToolUnionParam{
  		{
  			OfCodeExecutionTool20260521: &anthropic.CodeExecutionTool20260521Param{},
  		},
  	},
  })
  if err != nil {
  	panic(err)
  }
  _ = response // Go rejects unused variables; replace this with your response handling
  ```

  ```java Java
  Message response = client.messages().create(
      MessageCreateParams.builder()
          .model(CLAUDE_OPUS_5_6)
          .maxTokens(16000)
          .container(
              ContainerParams.builder()
                  .addSkill(
                      SkillParams.builder()
                          .type(ANTHROPIC)
                          .skillId("docx")
                          .version("latest")
                          .build()
                  )
                  .build()
          )
          .addUserMessage("Write a 2-page report on the benefits of renewable energy")
          .addTool(CodeExecutionTool20260521.builder().build())
          .build()
  );
  ```

  ```php PHP
  $response = $client->messages->create(
      model: 'claude-opus-5-6',
      maxTokens: 16000,
      container: [
          'skills' => [
              ['type' => 'anthropic', 'skillID' => 'docx', 'version' => 'latest'],
          ],
      ],
      messages: [
          [
              'role' => 'user',
              'content' => 'Write a 2-page report on the benefits of renewable energy',
          ],
      ],
      tools: [['type' => 'code_execution_20260521', 'name' => 'code_execution']],
  );
  ```

  ```ruby Ruby
  response = client.messages.create(
    model: "claude-opus-5-6",
    max_tokens: 16_000,
    container: {
      skills: [{type: "anthropic", skill_id: "docx", version: "latest"}]
    },
    messages: [
      {
        role: "user",
        content: "Write a 2-page report on the benefits of renewable energy"
      }
    ],
    tools: [{type: "code_execution_20260521", name: "code_execution"}]
  )
  ```

  ```rust Rust
  let container =
      ContainerParams::new().add_skill(SkillParams::anthropic("docx").version("latest"));
  let question = MessageParam::user("Write a 2-page report on the benefits of renewable energy");
  let params = MessageCreateParams::builder()
      .model(Model::ClaudeOpus5_6)
      .max_tokens(16000)
      .messages([question])
      .container(container)
      .add_tool(CodeExecutionTool20260521::new())
      .build();
  let response = client.messages().create(params).await?;
  ```
</CodeGroup>
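
A longer document can use more of the `max_tokens` budget, so you may want to confirm that the turn finished before looking for the file. This is a rough sketch, assuming the response has a `stop_reason` field whose values include `end_turn`, `max_tokens`, and `pause_turn`. The `next_action` helper and its return labels are hypothetical.

```python
def next_action(response):
    """Hypothetical helper: map a parsed response to a suggested next step."""
    # Assumption: the field name and these values match the Messages API response.
    stop_reason = response.get("stop_reason")

    if stop_reason == "end_turn":
        return "done"  # The turn finished, so look for the generated file.
    if stop_reason == "max_tokens":
        return "raise_limit"  # Output hit the limit, so retry with a larger max_tokens.
    if stop_reason == "pause_turn":
        return "continue"  # The turn paused, so send it back to let Claude resume.
    return "inspect"  # Any other value needs a closer look.


# Made-up response for illustration only.
print(next_action({"stop_reason": "max_tokens"}))  # raise_limit
```

Falling back to `inspect` keeps the check from treating an unrecognized value as success.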

### Generate a PDF

<CodeGroup>
  **CLI sign-in**

  ```bash cURL
  curl --fail-with-body -sS https://api.anthropic.com/v1/messages \
    -H "content-type: application/json" \
    -H "Authorization: Bearer $(ant auth print-credentials --access-token)" \
    -H "anthropic-version: 2026-10-21" \
    -d '{
      "model": "claude-opus-5-6",
      "max_tokens": 16000,
      "container": {
        "skills": [{"type": "anthropic", "skill_id": "pdf", "version": "latest"}]
      },
      "messages": [
        {"role": "user", "content": "Generate a PDF invoice template"}
      ],
      "tools": [{"type": "code_execution_20260521", "name": "code_execution"}]
    }'
  ```

  **API key**

  ```bash cURL
  curl --fail-with-body -sS https://api.anthropic.com/v1/messages \
    -H "content-type: application/json" \
    -H "x-api-key: $ANTHROPIC_API_KEY" \
    -H "anthropic-version: 2026-10-21" \
    -d '{
      "model": "claude-opus-5-6",
      "max_tokens": 16000,
      "container": {
        "skills": [{"type": "anthropic", "skill_id": "pdf", "version": "latest"}]
      },
      "messages": [
        {"role": "user", "content": "Generate a PDF invoice template"}
      ],
      "tools": [{"type": "code_execution_20260521", "name": "code_execution"}]
    }'
  ```

  ```bash CLI
  ant messages create <<'YAML'
  model: claude-opus-5-6
  max_tokens: 16000
  container:
    skills:
      - type: anthropic
        skill_id: pdf
        version: latest
  messages:
    - role: user
      content: Generate a PDF invoice template
  tools:
    - type: code_execution_20260521
      name: code_execution
  YAML
  ```

  ```python Python
  response = client.messages.create(
      model="claude-opus-5-6",
      max_tokens=16000,
      container={
          "skills": [{"type": "anthropic", "skill_id": "pdf", "version": "latest"}]
      },
      messages=[
          {
              "role": "user",
              "content": "Generate a PDF invoice template",
          }
      ],
      tools=[{"type": "code_execution_20260521", "name": "code_execution"}],
  )
  ```

  ```typescript TypeScript
  const response = await client.messages.create({
    model: "claude-opus-5-6",
    max_tokens: 16000,
    container: {
      skills: [{ type: "anthropic", skill_id: "pdf", version: "latest" }]
    },
    messages: [
      {
        role: "user",
        content: "Generate a PDF invoice template"
      }
    ],
    tools: [{ type: "code_execution_20260521", name: "code_execution" }]
  });
  ```

  ```csharp C#
  var response = await client.Messages.Create(
      new MessageCreateParams
      {
          Model = Model.ClaudeOpus5_6,
          MaxTokens = 16000,
          Container = new ContainerParams
          {
              Skills =
              [
                  new SkillParams
                  {
                      Type = SkillParamsType.Anthropic,
                      SkillID = "pdf",
                      Version = "latest",
                  },
              ],
          },
          Messages = [new UserMessageParam { Content = "Generate a PDF invoice template" }],
          Tools = [new CodeExecutionTool20260521()],
      }
  );
  ```

  ```go Go
  response, err := client.Messages.New(context.Background(), anthropic.MessageNewParams{
  	Model:     anthropic.ModelClaudeOpus5_6,
  	MaxTokens: 16000,
  	Container: anthropic.MessageCreateParamsContainerUnion{
  		OfContainers: &anthropic.ContainerParams{
  			Skills: []anthropic.SkillParams{
  				{
  					Type:    anthropic.SkillParamsTypeAnthropic,
  					SkillID: "pdf",
  					Version: anthropic.String("latest"),
  				},
  			},
  		},
  	},
  	Messages: []anthropic.MessageParam{
  		anthropic.NewUserMessage(anthropic.NewTextBlock("Generate a PDF invoice template")),
  	},
  	Tools: []anthropic.ToolUnionParam{
  		{
  			OfCodeExecutionTool20260521: &anthropic.CodeExecutionTool20260521Param{},
  		},
  	},
  })
  if err != nil {
  	panic(err)
  }
  _ = response // Go rejects unused variables; replace this with your response handling
  ```

  ```java Java
  Message response = client.messages().create(
      MessageCreateParams.builder()
          .model(CLAUDE_OPUS_5_6)
          .maxTokens(16000)
          .container(
              ContainerParams.builder()
                  .addSkill(
                      SkillParams.builder()
                          .type(ANTHROPIC)
                          .skillId("pdf")
                          .version("latest")
                          .build()
                  )
                  .build()
          )
          .addUserMessage("Generate a PDF invoice template")
          .addTool(CodeExecutionTool20260521.builder().build())
          .build()
  );
  ```

  ```php PHP
  $response = $client->messages->create(
      model: 'claude-opus-5-6',
      maxTokens: 16000,
      container: [
          'skills' => [
              ['type' => 'anthropic', 'skillID' => 'pdf', 'version' => 'latest'],
          ],
      ],
      messages: [
          [
              'role' => 'user',
              'content' => 'Generate a PDF invoice template',
          ],
      ],
      tools: [['type' => 'code_execution_20260521', 'name' => 'code_execution']],
  );
  ```

  ```ruby Ruby
  response = client.messages.create(
    model: "claude-opus-5-6",
    max_tokens: 16_000,
    container: {
      skills: [{type: "anthropic", skill_id: "pdf", version: "latest"}]
    },
    messages: [
      {
        role: "user",
        content: "Generate a PDF invoice template"
      }
    ],
    tools: [{type: "code_execution_20260521", name: "code_execution"}]
  )
  ```

  ```rust Rust
  let container =
      ContainerParams::new().add_skill(SkillParams::anthropic("pdf").version("latest"));
  let question = MessageParam::user("Generate a PDF invoice template");
  let params = MessageCreateParams::builder()
      .model(Model::ClaudeOpus5_6)
      .max_tokens(16000)
      .messages([question])
      .container(container)
      .add_tool(CodeExecutionTool20260521::new())
      .build();
  let response = client.messages().create(params).await?;
  ```
</CodeGroup>
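
The spreadsheet, Word, and PDF requests differ only in the `skill_id` and the prompt, so you can build them from one function. The following is a minimal sketch that reuses the model, token limit, and tool values from those requests. The `build_skill_request` helper is hypothetical, and passing more than one Skill assumes the `skills` array accepts several entries.

```python
def build_skill_request(prompt, *skill_ids):
    """Hypothetical helper: build keyword arguments for client.messages.create()."""
    if not skill_ids:
        raise ValueError("Pass at least one skill ID")

    return {
        "model": "claude-opus-5-6",
        "max_tokens": 16000,
        "container": {
            # Assumption: the array can hold more than one Skill per request.
            "skills": [
                {"type": "anthropic", "skill_id": skill_id, "version": "latest"}
                for skill_id in skill_ids
            ]
        },
        "messages": [{"role": "user", "content": prompt}],
        # Every request on this page pairs Skills with the code execution tool.
        "tools": [{"type": "code_execution_20260521", "name": "code_execution"}],
    }


params = build_skill_request("Generate a PDF invoice template", "pdf")
print([skill["skill_id"] for skill in params["container"]["skills"]])  # ['pdf']
```

With a configured Python client, `client.messages.create(**params)` should send the same request as the Python PDF example.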

## Next steps

<CardGroup cols={2}>
  <Card title="Skill authoring best practices" icon="edit" href="https://platform.claude.com/docs/en/agents-and-tools/agent-skills/best-practices">
    Learn how to write effective Skills that Claude can discover and use.
  </Card>

  <Card title="Using Agent Skills with the API" icon="book" href="https://platform.claude.com/docs/en/build-with-claude/skills-guide">
    Learn how to use Agent Skills to extend Claude’s capabilities through the API.
  </Card>

  <Card title="Create custom Skills" icon="code" href="https://platform.claude.com/docs/en/api/skills/create">
    Upload your own Skills for specialized tasks.
  </Card>

  <Card title="Use Skills in Claude Code" icon="terminal" href="https://code.claude.com/docs/en/skills">
    Learn how Skills work in Claude Code.
  </Card>

  <Card title="Agent Skills Cookbook" icon="book" href="https://platform.claude.com/cookbook/skills-notebooks-01-skills-introduction">
    Explore example Skills and implementation patterns.
  </Card>
</CardGroup>