---
title: Skill authoring best practices
url: https://platform.claude.com/docs/en/agents-and-tools/agent-skills/best-practices
description: Learn how to write effective Skills that Claude can discover and use successfully.
---

Good Skills are concise, well-structured, and tested with real usage. This guide walks through the practical authoring decisions that help Claude discover and use your Skills effectively.

For conceptual background on how Skills work, see [Agent Skills](https://platform.claude.com/docs/en/agents-and-tools/agent-skills/overview).

## Core principles

### Concise is key

The [context window](https://platform.claude.com/docs/en/build-with-claude/context-windows) is a public good. Your Skill shares the context window with everything else Claude needs, including:

* The system prompt
* Conversation history
* Other Skills’ metadata
* Your actual request

Not every token in your Skill has an immediate cost. At startup, only the metadata (name and description) from all Skills is pre-loaded. Claude reads `SKILL.md` only when the Skill becomes relevant, and reads additional files only as needed. However, being concise in `SKILL.md` still matters: once Claude loads it, every token competes with conversation history and other context.
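
The three loading stages can be sketched as a small cost model. This is a minimal illustration, not how the runtime is implemented: the `Skill` class, the `context_cost` function, and every token count are hypothetical.

```python
from dataclasses import dataclass, field


@dataclass
class Skill:
    # Hypothetical model; real token counts depend on your files and the tokenizer.
    name: str
    metadata_tokens: int  # name and description, loaded at startup
    body_tokens: int  # SKILL.md, loaded once the Skill becomes relevant
    file_tokens: dict = field(default_factory=dict)  # extra files, read as needed


def context_cost(skills, triggered, files_read):
    """Sum the tokens in context, given triggered Skills and (skill, file) reads."""
    total = sum(s.metadata_tokens for s in skills)  # paid for every Skill
    for s in skills:
        if s.name in triggered:
            total += s.body_tokens
            total += sum(
                tokens
                for path, tokens in s.file_tokens.items()
                if (s.name, path) in files_read
            )
    return total


# Made-up sizes, for illustration only.
skills = [
    Skill("processing-pdfs", 50, 2000, {"forms.md": 3000, "reference.md": 8000}),
    Skill("analyzing-spreadsheets", 50, 1500),
]
pdf = {"processing-pdfs"}
print(context_cost(skills, set(), set()))  # 100
print(context_cost(skills, pdf, set()))  # 2100
print(context_cost(skills, pdf, {("processing-pdfs", "forms.md")}))  # 5100
```

Under these assumptions, the body is paid for every time the Skill triggers, while `reference.md` costs nothing until it is read.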

**Default assumption:** Claude is already very smart

Only add context Claude doesn’t already have. Challenge each piece of information:

* “Does Claude really need this explanation?”
* “Can I assume Claude has this information?”
* “Does this paragraph justify its token cost?”

**Good example: Concise** (approximately 50 tokens):

````markdown
## Extract PDF text

Use pdfplumber for text extraction:

```python
import pdfplumber

with pdfplumber.open("file.pdf") as pdf:
    text = pdf.pages[0].extract_text()
```
````

**Bad example: Too verbose** (approximately 150 tokens):

```markdown
## Extract PDF text

PDF (Portable Document Format) files are a common file format that contains
text, images, and other content. To extract text from a PDF, you'll need to
use a library. There are many libraries available for PDF processing, but
pdfplumber is recommended because it's easy to use and handles most cases well.
First, you'll need to install it using pip. Then you can use the code below...
```

The concise version assumes Claude already has information about PDFs and how libraries work.
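
To decide which paragraphs to challenge first, you could rank them by estimated size. This sketch uses roughly 2.5 characters per token (1M tokens is roughly 2.5M Unicode characters on the current tokenizer), which is a coarse heuristic rather than Claude’s actual tokenizer; `paragraph_costs` is a hypothetical helper.

```python
import math

CHARS_PER_TOKEN = 2.5  # Rough heuristic, not a real tokenizer.


def paragraph_costs(markdown):
    """Return (estimated_tokens, paragraph) pairs, most expensive first."""
    paragraphs = [p.strip() for p in markdown.split("\n\n") if p.strip()]
    costs = [(math.ceil(len(p) / CHARS_PER_TOKEN), p) for p in paragraphs]
    return sorted(costs, key=lambda pair: pair[0], reverse=True)


draft = (
    "## Extract PDF text\n\n"
    "PDF (Portable Document Format) files are a common file format that "
    "contains text, images, and other content.\n\n"
    "Use pdfplumber for text extraction."
)
for tokens, paragraph in paragraph_costs(draft):
    print(tokens, paragraph[:40])
```

The estimates are only useful for comparing paragraphs with each other; the largest ones are the best candidates for trimming.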

### Set appropriate degrees of freedom

Match the level of specificity to the task’s fragility and variability.

**High freedom** (text-based instructions):

Use when:

* Multiple approaches are valid
* Decisions depend on context
* Heuristics guide the approach

Example:

```markdown
## Code review process

1. Analyze the code structure and organization
2. Check for potential bugs or edge cases
3. Suggest improvements for readability and maintainability
4. Verify adherence to project conventions
```

**Medium freedom** (pseudocode or scripts with parameters):

Use when:

* A preferred pattern exists
* Some variation is acceptable
* Configuration affects behavior

Example:

````markdown
## Generate report

Use this template and customize as needed:

```python
def generate_report(data, format="markdown", include_charts=True):
    # Process data
    # Generate output in specified format
    # Optionally include visualizations
    ...  # Placeholder body: implement the three steps for the task at hand
```
````

**Low freedom** (specific scripts, few or no parameters):

Use when:

* Operations are fragile and error-prone
* Consistency is critical
* A specific sequence must be followed

Example:

````markdown
## Database migration

Run exactly this script:

```bash
python scripts/migrate.py --verify --backup
```

Do not modify the command or add additional flags.
````

**Analogy:** Think of Claude as a robot exploring a path:

* **Narrow bridge with cliffs on both sides:** There’s only one safe way forward. Provide specific guardrails and exact instructions (low freedom). Example: database migrations that must run in exact sequence.
* **Open field with no hazards:** Many paths lead to success. Give general direction and trust Claude to find the best route (high freedom). Example: code reviews where context determines the best approach.

### Test with all models you plan to use

Skills build on a model’s existing capabilities, so their effectiveness depends on the underlying model. Test your Skill with every model you plan to use it with.

**Testing considerations by model:**

* **Claude Haiku** (fast, economical): Does the Skill provide enough guidance?
* **Claude Sonnet** (balanced): Is the Skill clear and efficient?
* **Claude Opus** (powerful reasoning): Does the Skill avoid over-explaining?

What works perfectly for Opus might need more detail for Haiku. If you plan to use your Skill across multiple models, aim for instructions that work well with all of them.

## Skill structure

<Note>
  **YAML frontmatter:** The `SKILL.md` frontmatter requires two fields:

  `name`:

  * Maximum 64 characters
  * Must contain only lowercase letters, numbers, and hyphens
  * Cannot contain XML tags
  * Cannot contain reserved words: `anthropic`, `claude`

  `description`:

  * Must be non-empty
  * Maximum 1,024 characters
  * Cannot contain XML tags
  * Should describe what the Skill does and when to use it

  For complete Skill structure details, see [Skill structure](https://platform.claude.com/docs/en/agents-and-tools/agent-skills/overview#skill-structure) in Agent Skills.
</Note>
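
These rules are mechanical enough to check before you upload a Skill. The following is a minimal sketch, not the platform’s validator: `validate_frontmatter` is a hypothetical helper, and both the XML-tag pattern and the substring match for reserved words are assumptions.

```python
import re

RESERVED = ("anthropic", "claude")
# Assumption: anything shaped like an opening or closing tag counts as XML.
XML_TAG = re.compile(r"</?[A-Za-z][^>]*>")


def validate_frontmatter(name, description):
    """Return a list of rule violations; an empty list means none were found."""
    errors = []
    if len(name) > 64:
        errors.append("name is longer than 64 characters")
    # The character check also rules out XML tags in the name.
    if not re.fullmatch(r"[a-z0-9-]+", name):
        errors.append("name must use lowercase letters, numbers, and hyphens")
    # Assumption: a reserved word anywhere in the name is a violation.
    if any(word in name.lower() for word in RESERVED):
        errors.append("name contains a reserved word")
    if not description.strip():
        errors.append("description is empty")
    if len(description) > 1024:
        errors.append("description is longer than 1,024 characters")
    if XML_TAG.search(description):
        errors.append("description contains an XML tag")
    return errors


print(validate_frontmatter("pdf-processing", "Extracts text from PDFs."))  # []
print(validate_frontmatter("claude-tools", ""))
# ['name contains a reserved word', 'description is empty']
```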

### Naming conventions

Use consistent naming patterns to make Skills easier to reference and discuss. Consider using **gerund form** (verb + -ing) for Skill names, as this clearly describes the activity or capability the Skill provides.

Remember that the `name` field must use lowercase letters, numbers, and hyphens only.

**Good naming examples (gerund form):**

* `processing-pdfs`
* `analyzing-spreadsheets`
* `managing-databases`
* `testing-code`
* `writing-documentation`

**Acceptable alternatives:**

* Noun phrases: `pdf-processing`, `spreadsheet-analysis`
* Action-oriented: `process-pdfs`, `analyze-spreadsheets`

**Avoid:**

* Vague names: `helper`, `utils`, `tools`
* Overly generic: `documents`, `data`, `files`
* Reserved words: `anthropic-helper`, `claude-tools`
* Inconsistent patterns within your Skill collection

Consistent naming makes it easier to:

* Reference Skills in documentation and conversations
* Understand what a Skill does from its name
* Organize and search through multiple Skills
* Maintain a professional, cohesive Skill library
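
One way to spot mixed patterns in a collection is to group names by form. This sketch assumes a name is a gerund when its first word ends in “ing”; `classify` and `naming_report` are hypothetical helpers.

```python
from collections import defaultdict

# Vague and overly generic names listed in this guide.
VAGUE = {"helper", "utils", "tools", "documents", "data", "files"}


def classify(name):
    """Label a Skill name as vague, gerund, or other."""
    if name in VAGUE:
        return "vague"
    # Assumption: a first word ending in "ing" is a gerund ("string" is not).
    if name.split("-")[0].endswith("ing"):
        return "gerund"
    return "other"


def naming_report(names):
    """Group names by label so that mixed patterns stand out."""
    report = defaultdict(list)
    for name in names:
        report[classify(name)].append(name)
    return dict(report)


print(naming_report(["processing-pdfs", "testing-code", "pdf-processing", "utils"]))
# {'gerund': ['processing-pdfs', 'testing-code'], 'other': ['pdf-processing'], 'vague': ['utils']}
```

A report with both `gerund` and `other` entries suggests the collection may be mixing conventions.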

### Writing effective descriptions

The `description` field makes Skill discovery possible and should include both what the Skill does and when to use it.

<Warning>
  **Always write in third person.** The description is injected into the system prompt, and an inconsistent point of view can cause discovery problems.

  * **Good:** “Processes Excel files and generates reports”
  * **Avoid:** “I can help you process Excel files”
  * **Avoid:** “You can use this to process Excel files”
</Warning>

**Be specific and include key terms.** Name the specific triggers and contexts that should prompt Claude to use the Skill.

Each Skill has exactly one description field, and it is critical for Skill selection: Claude uses it to choose the right Skill from potentially 100+ available Skills. The description must give Claude enough detail to decide when to select this Skill; the rest of `SKILL.md` provides the implementation details.

Effective examples:

**PDF Processing skill:**

```yaml
description: Extract text and tables from PDF files, fill forms, merge documents. Use when working with PDF files or when the user mentions PDFs, forms, or document extraction.
```

**Excel Analysis skill:**

```yaml
description: Analyze Excel spreadsheets, create pivot tables, generate charts. Use when analyzing Excel files, spreadsheets, tabular data, or .xlsx files.
```

**Git Commit Helper skill:**

```yaml
description: Generate descriptive commit messages by analyzing git diffs. Use when the user asks for help writing commit messages or reviewing staged changes.
```

Avoid vague descriptions such as these:

```yaml
description: Helps with documents
```

```yaml
description: Processes data
```

```yaml
description: Does stuff with files
```
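
A rough lint can catch the most common description problems: first or second person, no stated trigger, and too little detail. In this sketch, the pronoun list, the “Use when” check, and the ten-word minimum are assumptions, and `lint_description` is a hypothetical helper.

```python
import re

# Assumption: these pronouns signal first or second person ("I/O" also matches).
PERSON = re.compile(r"\b(I|me|my|you|your)\b", re.IGNORECASE)
MIN_WORDS = 10  # Assumption: arbitrary threshold for "too vague".


def lint_description(description):
    """Return warnings for a description; these are hints, not hard rules."""
    warnings = []
    if PERSON.search(description):
        warnings.append("not in third person")
    if "use when" not in description.lower():
        warnings.append("no trigger clause")
    if len(description.split()) < MIN_WORDS:
        warnings.append("possibly too vague")
    return warnings


print(lint_description("Helps with documents"))
# ['no trigger clause', 'possibly too vague']
print(lint_description(
    "Analyzes Excel spreadsheets and creates pivot tables. "
    "Use when analyzing .xlsx files."
))  # []
```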

### Progressive disclosure patterns

`SKILL.md` serves as an overview that points Claude to detailed materials as needed, like a table of contents in an onboarding guide. For an explanation of how progressive disclosure works, see [How Skills work](https://platform.claude.com/docs/en/agents-and-tools/agent-skills/overview#how-skills-work) in the overview.

**Practical guidance:**

* Keep the `SKILL.md` body under 500 lines for optimal performance.
* Split content into separate files when approaching this limit.
* Use the following patterns to organize instructions, code, and resources effectively.
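
The 500-line guideline applies to the body, so a check should skip the frontmatter. A minimal sketch, assuming the frontmatter sits between two `---` lines at the top of the file; the function names and the 80% warning threshold are hypothetical.

```python
def body_line_count(text):
    """Count the lines of SKILL.md that follow the YAML frontmatter."""
    lines = text.splitlines()
    if lines and lines[0].strip() == "---":
        for i, line in enumerate(lines[1:], start=1):
            if line.strip() == "---":  # closing delimiter
                return len(lines) - (i + 1)
    return len(lines)  # no frontmatter found


def size_status(text, limit=500, warn_ratio=0.8):
    """Report whether the body is under, approaching, or over the limit."""
    count = body_line_count(text)
    if count >= limit:
        return "over limit"
    if count >= limit * warn_ratio:  # Assumption: 80% counts as "approaching".
        return "consider splitting"
    return "ok"


sample = "---\nname: a\ndescription: b\n---\n" + "line\n" * 420
print(body_line_count(sample), size_status(sample))  # 420 consider splitting
```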

#### Visual overview: From simple to complex

A basic Skill starts with just a `SKILL.md` file containing metadata and instructions:

<Frame>
  ![Simple SKILL.md file showing YAML frontmatter and markdown body](https://platform.claude.com/docs/images/agent-skills-simple-file.svg)

  * A simple `SKILL.md` file: `pdf/SKILL.md`, from top to bottom
    * YAML frontmatter, between `---` delimiters
      * `name: PDF Processing` (as shown in the figure; a value that satisfies the `name` rules would be `pdf-processing`)
      * `description: Comprehensive PDF toolkit for extracting text and tables, merging/splitting documents, and filling-out forms.`
    * Markdown body
      * `## Overview`
        * This guide covers essential PDF processing operations using Python libraries and command-line tools. For advanced features, JavaScript libraries, and detailed examples, see `./reference.md`. If you need to fill out a PDF form, read `./forms.md` and follow its instructions.
      * `## Quick Start` (a Python code block)
        * `from pypdf import PdfReader, PdfWriter`
        * `# Read a PDF`
        * `reader = PdfReader("document.pdf")`
        * `print(f"Pages: {len(reader.pages)}")`
        * `# Extract text`
        * `text = ""`
        * `for page in reader.pages:`
          * `text += page.extract_text()`
</Frame>

As your Skill grows, you can bundle additional content that Claude loads only when needed:

<Frame>
  ![Bundling additional reference files such as reference.md and forms.md.](https://platform.claude.com/docs/images/agent-skills-bundling-content.svg)

  * Bundling additional content
  * Files
    * pdf/SKILL.md
      * Parts of the file, from top to bottom
        * YAML Frontmatter
          * \---
          * name: PDF Processing
          * description: Comprehensive PDF toolkit for extracting text and
          * tables, merging/splitting documents, and filling-out forms.
          * \---
        * Markdown
          * \## Overview
          * This guide covers essential PDF processing operations using Python
          * libraries and command-line tools. For advanced features,
          * JavaScript libraries, and detailed examples, see ./reference.md.
          * If you need to fill out a PDF form, read ./forms.md and follow its
          * instructions.
          * \## Quick Start
          * \`\`\`python
          * from pypdf import PdfReader, PdfWriter
          * \# Read a PDF
          * reader = PdfReader("document.pdf")
          * print(f"Pages: \{len(reader.pages)}")
          * \# Extract text
          * text = ""
          * for page in reader.pages:
          * text += page.extract\_text()
          * \`\`\`
          * The highlighted path ./reference.md refers to the file pdf/reference.md
          * The highlighted path ./forms.md refers to the file pdf/forms.md
    * pdf/reference.md
      * Contents of the file
        * \# PDF Processing Advanced Reference
        * This document contains advanced PDF processing features,
        * detailed examples, and additional libraries not covered
        * in the main skill instructions.
        * \## pypdfium2 Library (Apache/BSD License)
        * \### Overview
        * pypdfium2 is a Python binding for PDFium (Chromium's PDF
        * library). It's excellent for fast PDF rendering, image
        * generation, and serves as ...
    * pdf/forms.md
      * Contents of the file
        * If you need to fill out a PDF form, first check to see
        * if the PDF has fillable form fields. Run this script
        * from this file's directory:
        * \`python scripts/check\_fillable\_fields \<file.pdf>\`,
        * and depending on the result go to either the "Fillable
        * fields" or "Non-fillable fields" and follow those
        * instructions.
        * \# Fillable fields
        * If the PDF has fillable form fields:
        * \- Run this script from this file's directory:
        * \`python scripts/extract\_form\_field\_info.py \<input.pdf>
        * \<fields.json>\`.
        * ...
</Frame>

The complete Skill directory structure might look like this:

* `pdf/`

  * `SKILL.md`: Main instructions (loaded when triggered)

  * `FORMS.md`: Form-filling guide (loaded as needed)

  * `reference.md`: API reference (loaded as needed)

  * `examples.md`: Usage examples (loaded as needed)

  * `scripts/`

    * `analyze_form.py`: Utility script (run, not loaded)
    * `fill_form.py`: Form filling script
    * `validate.py`: Validation script

#### Pattern 1: High-level guide with references

````markdown
---
name: pdf-processing
description: Extracts text and tables from PDF files, fills forms, and merges documents. Use when working with PDF files or when the user mentions PDFs, forms, or document extraction.
---

# PDF Processing

## Quick start

Extract text with pdfplumber:
```python
import pdfplumber
with pdfplumber.open("file.pdf") as pdf:
    text = pdf.pages[0].extract_text()
```

## Advanced features

**Form filling**: See [FORMS.md](FORMS.md) for complete guide
**API reference**: See [REFERENCE.md](REFERENCE.md) for all methods
**Examples**: See [EXAMPLES.md](EXAMPLES.md) for common patterns
````

Claude loads `FORMS.md`, `REFERENCE.md`, or `EXAMPLES.md` only when needed.

#### Pattern 2: Domain-specific organization

For Skills with multiple domains, organize content by domain to avoid loading irrelevant context. When a user asks about sales metrics, Claude only needs to read sales-related schemas, not finance or marketing data. This keeps token usage low and context focused.

* `bigquery-skill/`

  * `SKILL.md` (overview and navigation)

  * `reference/`

    * `finance.md` (revenue, billing metrics)
    * `sales.md` (opportunities, pipeline)
    * `product.md` (API usage, features)
    * `marketing.md` (campaigns, attribution)

````markdown SKILL.md
# BigQuery Data Analysis

## Available datasets

**Finance**: Revenue, ARR, billing → See [reference/finance.md](reference/finance.md)
**Sales**: Opportunities, pipeline, accounts → See [reference/sales.md](reference/sales.md)
**Product**: API usage, features, adoption → See [reference/product.md](reference/product.md)
**Marketing**: Campaigns, attribution, email → See [reference/marketing.md](reference/marketing.md)

## Quick search

Find specific metrics using grep:

```bash
grep -i "revenue" reference/finance.md
grep -i "pipeline" reference/sales.md
grep -i "api usage" reference/product.md
```
````

#### Pattern 3: Conditional details

Show basic content and link to advanced content:

```markdown
# DOCX Processing

## Creating documents

Use docx-js for new documents. See [DOCX-JS.md](DOCX-JS.md).

## Editing documents

For simple edits, modify the XML directly.

**For tracked changes**: See [REDLINING.md](REDLINING.md)
**For OOXML details**: See [OOXML.md](OOXML.md)
```

Claude reads `REDLINING.md` or `OOXML.md` only when the user needs those features.

### Avoid deeply nested references

Claude might only partially read a file that is referenced from another referenced file. When it encounters nested references, it might preview content with commands such as `head -100` instead of reading the entire file, leaving it with incomplete information.

**Keep references one level deep from `SKILL.md`.** Link every reference file directly from `SKILL.md` so that Claude reads the complete file when it needs it.

**Bad example: Too deep:**

```markdown
# SKILL.md
See [advanced.md](advanced.md)...

# advanced.md
See [details.md](details.md)...

# details.md
Here's the actual information...
```

**Good example: One level deep:**

```markdown
# SKILL.md

**Basic usage**: [instructions in SKILL.md]
**Advanced features**: See [advanced.md](advanced.md)
**API reference**: See [reference.md](reference.md)
**Examples**: See [examples.md](examples.md)
```
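
You could detect nested references by walking the link graph and listing files that are reachable only through another reference file. This sketch assumes inline Markdown links whose targets are written relative to the Skill’s root directory; `md_links` and `nested_only` are hypothetical helpers.

```python
import re

# Matches [text](target.md) with an optional #anchor after the file name.
LINK = re.compile(r"\[[^\]]*\]\(([^)#\s]+\.md)(?:#[^)]*)?\)")


def md_links(text):
    """Return local .md link targets, ignoring external URLs."""
    return {target for target in LINK.findall(text) if "://" not in target}


def nested_only(files):
    """List files reachable from SKILL.md only through another file.

    Assumption: `files` maps root-relative paths to their contents.
    """
    direct = md_links(files["SKILL.md"])
    seen = {"SKILL.md"}
    stack = list(direct)
    while stack:  # depth-first walk over the link graph
        path = stack.pop()
        if path not in seen:
            seen.add(path)
            stack.extend(md_links(files.get(path, "")))
    return sorted(seen - direct - {"SKILL.md"})


too_deep = {
    "SKILL.md": "See [advanced.md](advanced.md)",
    "advanced.md": "See [details.md](details.md)",
    "details.md": "Here's the actual information",
}
print(nested_only(too_deep))  # ['details.md']
```

Any file in the result is a candidate for a direct link from `SKILL.md`.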

### Structure longer reference files with a table of contents

For reference files longer than 100 lines, include a table of contents at the top. Claude can then see the full scope of the available information even when it previews only part of the file.

**Example:**

```markdown
# API Reference

## Contents
- Authentication and setup
- Core methods (create, read, update, delete)
- Advanced features (batch operations, webhooks)
- Error handling patterns
- Code examples

## Authentication and setup
...

## Core methods
...
```

Claude can then read the complete file or jump to specific sections as needed.
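
A contents list can drift out of date as a file grows, so you might generate it from the headings. A minimal sketch, assuming sections use `##` headings and code fences are not nested; both function names are hypothetical.

```python
FENCE = "`" * 3


def needs_contents(text, threshold=100):
    """True if the file exceeds the threshold and has no Contents heading."""
    lines = [line.strip() for line in text.splitlines()]
    return len(lines) > threshold and "## Contents" not in lines


def build_contents(text):
    """Build a Contents section from level-2 headings outside code fences."""
    headings, in_code = [], False
    for line in text.splitlines():
        if line.lstrip().startswith(FENCE):
            in_code = not in_code  # Assumption: fences are not nested.
        elif not in_code and line.startswith("## "):
            title = line[3:].strip()
            if title != "Contents":
                headings.append(title)
    return "\n".join(["## Contents"] + [f"- {title}" for title in headings])


reference = "# API Reference\n\n## Authentication and setup\n...\n## Core methods\n..."
print(build_contents(reference))
# ## Contents
# - Authentication and setup
# - Core methods
```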

For details on how this filesystem-based architecture makes progressive disclosure possible, see the [Runtime environment](https://platform.claude.com/docs/en/agents-and-tools/agent-skills/best-practices#runtime-environment) section later in this guide.

## Workflows and feedback loops

### Use workflows for complex tasks

Break complex operations into clear, sequential steps. For particularly complex workflows, provide a checklist that Claude can copy into its response and check off as it progresses.

**Example 1: Research synthesis workflow** (for Skills without code):

````markdown
## Research synthesis workflow

Copy this checklist and track your progress:

```
Research Progress:
- [ ] Step 1: Read all source documents
- [ ] Step 2: Identify key themes
- [ ] Step 3: Cross-reference claims
- [ ] Step 4: Create structured summary
- [ ] Step 5: Verify citations
```

**Step 1: Read all source documents**

Review each document in the `sources/` directory. Note the main arguments and supporting evidence.

**Step 2: Identify key themes**

Look for patterns across sources. What themes appear repeatedly? Where do sources agree or disagree?

**Step 3: Cross-reference claims**

For each major claim, verify it appears in the source material. Note which source supports each point.

**Step 4: Create structured summary**

Organize findings by theme. Include:
- Main claim
- Supporting evidence from sources
- Conflicting viewpoints (if any)

**Step 5: Verify citations**

Check that every claim references the correct source document. If citations are incomplete, return to Step 3.
````

This example shows how workflows apply to analysis tasks that don’t require code. The checklist pattern works for any complex, multistep process.

**Example 2: PDF form filling workflow** (for Skills with code):

````markdown
## PDF form filling workflow

Copy this checklist and check off items as you complete them:

```
Task Progress:
- [ ] Step 1: Analyze the form (run analyze_form.py)
- [ ] Step 2: Create field mapping (edit fields.json)
- [ ] Step 3: Validate mapping (run validate_fields.py)
- [ ] Step 4: Fill the form (run fill_form.py)
- [ ] Step 5: Verify output (run verify_output.py)
```

**Step 1: Analyze the form**

Run: `python scripts/analyze_form.py input.pdf`

This extracts form fields and their locations, saving to `fields.json`.

**Step 2: Create field mapping**

Edit `fields.json` to add values for each field.

**Step 3: Validate mapping**

Run: `python scripts/validate_fields.py fields.json`

Fix any validation errors before continuing.

**Step 4: Fill the form**

Run: `python scripts/fill_form.py input.pdf fields.json output.pdf`

**Step 5: Verify output**

Run: `python scripts/verify_output.py output.pdf`

If verification fails, return to Step 2.
````

Clear steps make Claude less likely to skip critical validation. The checklist helps both you and Claude track progress through multistep workflows.
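
Step 3 of the PDF workflow depends on a validator whose messages Claude can act on. The sketch below shows what the core of such a check might look like; it is not the actual `validate_fields.py`. It reads `fields.json` as an object keyed by field name, the output format shown for `analyze_form.py` later in this guide; the `required`, `value`, and `options` keys are this sketch’s own sample data.

```python
import json


def validate_fields(fields):
    """Return one specific, actionable message per problem found."""
    errors = []
    for name, item in fields.items():
        # Each entry is keyed by its field name.
        value = item.get("value")
        if value is None or value == "":
            if item.get("required"):
                errors.append(f"{name}: required value is missing")
            continue
        options = item.get("options")
        if options and value not in options:
            errors.append(f"{name}: {value!r} is not one of {options}")
    return errors


# Hypothetical fields.json contents.
sample = json.loads("""{
  "state": {"type": "text", "x": 100, "y": 200, "required": true, "value": "XX", "options": ["CA", "NY"]},
  "date": {"type": "text", "x": 150, "y": 500, "required": true, "value": ""}
}""")
for error in validate_fields(sample):
    print(error)
# state: 'XX' is not one of ['CA', 'NY']
# date: required value is missing
```

Naming the field and listing the allowed values gives Claude what it needs to correct the mapping in Step 2.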

### Implement feedback loops

**Common pattern:** Run validator → fix errors → repeat

This pattern improves output quality because Claude checks its work against explicit criteria and fixes problems before moving on.

**Example 1: Style guide compliance** (for Skills without code):

```markdown
## Content review process

1. Draft your content following the guidelines in STYLE_GUIDE.md
2. Review against the checklist:
   - Check terminology consistency
   - Verify examples follow the standard format
   - Confirm all required sections are present
3. If issues found:
   - Note each issue with specific section reference
   - Revise the content
   - Review the checklist again
4. Only proceed when all requirements are met
5. Finalize and save the document
```

This shows the validation loop pattern using reference documents instead of scripts. The “validator” is `STYLE_GUIDE.md`, and Claude performs the check by reading and comparing.

**Example 2: Document editing process** (for Skills with code):

```markdown
## Document editing process

1. Make your edits to `word/document.xml`
2. **Validate immediately**: `python ooxml/scripts/validate.py unpacked_dir/`
3. If validation fails:
   - Review the error message carefully
   - Fix the issues in the XML
   - Run validation again
4. **Only proceed when validation passes**
5. Rebuild: `python ooxml/scripts/pack.py unpacked_dir/ output.docx`
6. Test the output document
```

The validation loop catches XML errors right after each edit, before the document is rebuilt.
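
The control flow of the loop can be sketched in code. Here a well-formedness check from the standard library stands in for `validate.py` (it does not validate OOXML), the `fix` callback stands in for Claude’s edit, and the function names and retry limit are hypothetical.

```python
import xml.etree.ElementTree as ET


def validate_and_fix(draft, validate, fix, max_fixes=3):
    """Run validator, fix errors, repeat; return only a draft that passes."""
    errors = validate(draft)
    for _ in range(max_fixes):  # Assumption: cap retries to avoid looping forever.
        if not errors:
            break
        draft = fix(draft, errors)
        errors = validate(draft)
    if errors:
        raise RuntimeError(f"still failing validation: {errors}")
    return draft


def check_xml(text):
    """Stand-in validator: reports whether the text is well-formed XML."""
    try:
        ET.fromstring(text)
    except ET.ParseError as exc:
        return [str(exc)]
    return []


def close_root(text, errors):
    """Stand-in for Claude's edit: appends the missing closing tag."""
    return text + "</doc>"


print(validate_and_fix("<doc><p>Hi</p>", check_xml, close_root))
# <doc><p>Hi</p></doc>
```

Raising an error when the retries run out mirrors the rule to proceed only when validation passes.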

## Content guidelines

### Avoid time-sensitive information

Don’t include information that will become outdated.

**Bad example: Time-sensitive** (will become wrong):

```markdown
If you're doing this before August 2025, use the old API.
After August 2025, use the new API.
```

**Good example** (use “old patterns” section):

```markdown
## Current method

Use the v2 API endpoint: `api.example.com/v2/messages`

## Old patterns

<details>
<summary>Legacy v1 API (deprecated 2025-08)</summary>

The v1 API used: `api.example.com/v1/messages`

This endpoint is no longer supported.
</details>
```

The old patterns section provides historical context without cluttering the main content.
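
A simple scan could flag date-conditional instructions that appear outside the old patterns section. The trigger words and date format in this sketch are assumptions, and `time_sensitive_lines` is a hypothetical helper that will miss other phrasings.

```python
import re

MONTHS = (
    "January|February|March|April|May|June|July|"
    "August|September|October|November|December"
)
# Assumption: phrases such as "before August 2025" or "until 2026".
DATED = re.compile(
    r"\b(?:before|after|until|as of)\s+(?:(?:" + MONTHS + r")\s+)?(?:19|20)\d\d\b",
    re.IGNORECASE,
)


def time_sensitive_lines(text):
    """Return line numbers with dated wording outside '## Old patterns'."""
    flagged, in_old_patterns = [], False
    for number, line in enumerate(text.splitlines(), start=1):
        if line.startswith("## "):
            in_old_patterns = line.strip().lower() == "## old patterns"
        elif not in_old_patterns and DATED.search(line):
            flagged.append(number)
    return flagged


doc = (
    "If you're doing this before August 2025, use the old API.\n"
    "## Old patterns\n"
    "Before August 2025, the v1 API was used."
)
print(time_sensitive_lines(doc))  # [1]
```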

### Use consistent terminology

Choose one term and use it throughout the Skill:

**Good example: Consistent:**

* Always “API endpoint”
* Always “field”
* Always “extract”

**Bad example: Inconsistent:**

* Mix “API endpoint,” “URL,” “API route,” “path”
* Mix “field,” “box,” “element,” “control”
* Mix “extract,” “pull,” “get,” “retrieve”

Consistency helps Claude parse and follow instructions.
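
Once you have chosen your terms, a short script could list stray synonyms for review. This sketch reuses the terms from the lists above; `find_variants` is a hypothetical helper, and whole-word matching is an assumption that ignores inflected forms such as “pulling.”

```python
import re

# Preferred term mapped to the variants to avoid.
PREFERRED = {
    "API endpoint": ["URL", "API route", "path"],
    "field": ["box", "element", "control"],
    "extract": ["pull", "get", "retrieve"],
}


def find_variants(text):
    """Return (line_number, variant, preferred_term) for each match."""
    hits = []
    for number, line in enumerate(text.splitlines(), start=1):
        for preferred, variants in PREFERRED.items():
            for variant in variants:
                # Assumption: case-insensitive, whole-word matches only.
                if re.search(rf"\b{re.escape(variant)}\b", line, re.IGNORECASE):
                    hits.append((number, variant, preferred))
    return hits


print(find_variants("Pull the value from each box."))
# [(1, 'box', 'field'), (1, 'pull', 'extract')]
```

Treat the hits as prompts for review rather than automatic replacements, because a word like “path” might correctly refer to a file path.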

## Common patterns

### Template pattern

Provide templates for output format. Match the level of strictness to your needs.

**For strict requirements** (such as API responses or data formats):

````markdown
## Report structure

ALWAYS use this exact template structure:

```markdown
# [Analysis Title]

## Executive summary
[One-paragraph overview of key findings]

## Key findings
- Finding 1 with supporting data
- Finding 2 with supporting data
- Finding 3 with supporting data

## Recommendations
1. Specific actionable recommendation
2. Specific actionable recommendation
```
````
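
A strict template can be paired with a check that the output follows it. A minimal sketch that verifies only the title and the section headings, in order; `check_structure` is a hypothetical helper.

```python
# Section headings from the strict template, in the required order.
REQUIRED = ["## Executive summary", "## Key findings", "## Recommendations"]


def check_structure(report):
    """Return structural problems; section contents are not inspected."""
    lines = [line.rstrip() for line in report.splitlines() if line.strip()]
    errors = []
    if not lines or not lines[0].startswith("# "):
        errors.append("report must start with a title")
    sections = [line for line in lines if line.startswith("## ")]
    if sections != REQUIRED:  # catches missing, extra, and reordered sections
        errors.append(f"expected sections {REQUIRED}, found {sections}")
    return errors


report = (
    "# Q4 sales\n\n## Executive summary\n...\n"
    "## Key findings\n...\n## Recommendations\n..."
)
print(check_structure(report))  # []
```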

**For flexible guidance** (when adaptation is useful):

````markdown
## Report structure

Here is a sensible default format, but use your best judgment based on the analysis:

```markdown
# [Analysis Title]

## Executive summary
[Overview]

## Key findings
[Adapt sections based on what you discover]

## Recommendations
[Tailor to the specific context]
```

Adjust sections as needed for the specific analysis type.
````

### Examples pattern

For Skills where output quality depends on seeing examples, provide input/output pairs as you would in regular prompting:

````markdown
## Commit message format

Generate commit messages following these examples:

**Example 1:**
Input: Added user authentication with JWT tokens
Output:
```
feat(auth): implement JWT-based authentication

Add login endpoint and token validation middleware
```

**Example 2:**
Input: Fixed bug where dates displayed incorrectly in reports
Output:
```
fix(reports): correct date formatting in timezone conversion

Use UTC timestamps consistently across report generation
```

**Example 3:**
Input: Updated dependencies and refactored error handling
Output:
```
chore: update dependencies and refactor error handling

- Upgrade lodash to 4.17.21
- Standardize error response format across endpoints
```

Follow this style: type(scope): brief description, then detailed explanation.
````

Examples convey the desired style and level of detail to Claude more clearly than descriptions alone.
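
When testing such a Skill, you might check whether generated messages have the same shape as the examples. This sketch infers the shape from the three samples (type, optional scope, blank line, body); the allowed types, the scope pattern, and `follows_style` are assumptions.

```python
import re

# Assumption: only the types seen in the examples; extend for your project.
HEADER = re.compile(r"(feat|fix|chore)(\([a-z0-9-]+\))?: \S.*")


def follows_style(message):
    """True for 'type(scope): description', a blank line, then a body."""
    lines = message.splitlines()
    return (
        len(lines) >= 3
        and HEADER.fullmatch(lines[0]) is not None
        and lines[1] == ""
        and lines[2].strip() != ""
    )


good = (
    "feat(auth): implement JWT-based authentication\n\n"
    "Add login endpoint and token validation middleware"
)
print(follows_style(good))  # True
print(follows_style("Added user authentication"))  # False
```

A check like this covers format only; tone and level of detail still come from the examples.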

### Conditional workflow pattern

Guide Claude through decision points:

```markdown
## Document modification workflow

1. Determine the modification type:

   **Creating new content?** → Follow "Creation workflow" below
   **Editing existing content?** → Follow "Editing workflow" below

2. Creation workflow:
   - Use docx-js library
   - Build document from scratch
   - Export to .docx format

3. Editing workflow:
   - Unpack existing document
   - Modify XML directly
   - Validate after each change
   - Repack when complete
```

<Tip>
  If workflows grow large or complicated, consider moving them into separate files and telling Claude to read the appropriate file for the current task.
</Tip>

## Evaluation and iteration

### Build evaluations first

**Create evaluations BEFORE writing extensive documentation.** This ensures your Skill solves real problems rather than documenting imagined ones.

**Evaluation-driven development:**

1. **Identify gaps:** Run Claude on representative tasks without a Skill. Document specific failures or missing context.
2. **Create evaluations:** Build three scenarios that test these gaps.
3. **Establish baseline:** Measure Claude’s performance without the Skill.
4. **Write minimal instructions:** Create just enough content to address the gaps and pass evaluations.
5. **Iterate:** Run evaluations, compare against baseline, and refine.

Because each instruction traces back to an observed failure, you avoid writing for requirements that might never materialize.

**Evaluation structure:**

```json
{
  "skills": ["pdf-processing"],
  "query": "Extract all text from this PDF file and save it to output.txt",
  "files": ["test-files/document.pdf"],
  "expected_behavior": [
    "Successfully reads the PDF file using an appropriate PDF processing library or command-line tool",
    "Extracts text content from all pages in the document without missing any pages",
    "Saves the extracted text to a file named output.txt in a clear, readable format"
  ]
}
```

<Note>
  This example demonstrates a data-driven evaluation with a simple testing rubric. There is not currently a built-in way to run these evaluations. You can create your own evaluation system. Evaluations are your source of truth for measuring Skill effectiveness.
</Note>
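
A homegrown harness might run each case with and without the Skill and compare the scores against the baseline. In this sketch, `run_agent` and `grade` are hypothetical callbacks you would supply; the stubs and their shortened rubric items exist only so the example runs and do not represent real results.

```python
def score(case, run_agent, grade, use_skills):
    """Run one case and return (behaviors_met, behaviors_total)."""
    skills = case["skills"] if use_skills else []
    output = run_agent(case["query"], case["files"], skills)
    results = [grade(output, item) for item in case["expected_behavior"]]
    return sum(results), len(results)


def compare(cases, run_agent, grade):
    """Return (query, baseline_score, skill_score) for each case."""
    return [
        (c["query"], score(c, run_agent, grade, False), score(c, run_agent, grade, True))
        for c in cases
    ]


def fake_agent(query, files, skills):
    # Hypothetical stub; replace with a call to your own agent setup.
    return "read pdf; all pages; saved output.txt" if skills else "read pdf"


def keyword_grade(output, behavior):
    # Hypothetical stub; a real rubric needs human or model-based grading.
    return behavior in output


case = {
    "skills": ["pdf-processing"],
    "query": "Extract text",
    "files": ["test-files/document.pdf"],
    "expected_behavior": ["read pdf", "all pages", "saved output.txt"],
}
print(compare([case], fake_agent, keyword_grade))
# [('Extract text', (1, 3), (3, 3))]
```

Passing the agent and grader in as arguments lets you reuse the same cases across every model you plan to support.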

### Develop Skills iteratively with Claude

The most effective Skill development process involves Claude itself. Work with one instance of Claude (“Claude A”) to create a Skill that other instances (“Claude B”) use. Claude A helps you design and refine instructions, and Claude B tests them on real tasks. This works because Claude models can both write effective agent instructions and identify what information agents need.

**Creating a new Skill:**

1. **Complete a task without a Skill:** Work through a problem with Claude A using normal prompting. As you work, you’ll naturally provide context, explain preferences, and share procedural knowledge. Notice what information you repeatedly provide.

2. **Identify the reusable pattern:** After completing the task, identify what context you provided that would be useful for similar future tasks.

   **Example:** If you worked through a BigQuery analysis, you might have provided table names, field definitions, filtering rules (such as “always exclude test accounts”), and common query patterns.

3. **Ask Claude A to create a Skill:** “Create a Skill that captures this BigQuery analysis pattern we just used. Include the table schemas, naming conventions, and the rule about filtering test accounts.”

   <Tip>
     Claude models handle the Skill format and structure natively. You don’t need special system prompts or a “writing skills” Skill to get Claude’s help. Ask Claude to create a Skill, and it generates a properly structured `SKILL.md` with appropriate frontmatter and body content.
   </Tip>

4. **Review for conciseness:** Check that Claude A hasn’t added unnecessary explanations. If it has, ask: “Remove the explanation about what win rate means. Claude already knows that.”

5. **Improve information architecture:** Ask Claude A to organize the content more effectively. For example: “Organize this so the table schema is in a separate reference file. We might add more tables later.”

6. **Test on similar tasks:** Use the Skill with Claude B (a fresh instance with the Skill loaded) on related use cases. Observe whether Claude B finds the right information, applies rules correctly, and handles the task successfully.

7. **Iterate based on observation:** If Claude B struggles or misses something, return to Claude A with specifics: “When Claude used this Skill, it forgot to filter by date for Q4. Should we add a section about date filtering patterns?”

**Iterating on existing Skills:**

The same two-instance pattern applies when improving Skills. You cycle through:

* **Working with Claude A** (the expert who helps refine the Skill)
* **Testing with Claude B** (the agent using the Skill to perform real work)
* **Observing Claude B’s behavior** and bringing insights back to Claude A

A typical iteration follows these steps:

1. **Use the Skill in real workflows:** Give Claude B (with the Skill loaded) actual tasks, not test scenarios.

2. **Observe Claude B’s behavior:** Note where it struggles, succeeds, or makes unexpected choices.

   **Example observation:** “When I asked Claude B for a regional sales report, it wrote the query but forgot to filter out test accounts, even though the Skill mentions this rule.”

3. **Return to Claude A for improvements:** Share the current `SKILL.md` and describe what you observed. Ask: “I noticed Claude B forgot to filter test accounts when I asked for a regional report. The Skill mentions filtering, but maybe it’s not prominent enough?”

4. **Review Claude A’s recommendations:** Claude A might recommend reorganizing to make rules more prominent, using stronger language such as “MUST filter” instead of “always filter,” or restructuring the workflow section.

5. **Apply and test changes:** Update the Skill with Claude A’s refinements, then test again with Claude B on similar requests.

6. **Repeat based on usage:** Continue this observe-refine-test cycle as you encounter new scenarios. Each iteration improves the Skill based on real agent behavior, not assumptions.

**Gathering team feedback:**

1. Share Skills with teammates and observe their usage.
2. Ask: Does the Skill activate when expected? Are instructions clear? What’s missing?
3. Incorporate feedback to address gaps that your own usage didn’t reveal.

**Why this approach works:** Claude A identifies agent needs, you provide domain expertise, Claude B reveals gaps through real usage, and iterative refinement improves Skills based on observed behavior rather than assumptions.

### Observe how Claude navigates Skills

As you iterate on Skills, pay attention to how Claude actually uses them in practice. Watch for:

* **Unexpected exploration paths:** Does Claude read files in an order you didn’t anticipate? This might indicate your structure isn’t as intuitive as you thought.
* **Missed connections:** Does Claude fail to follow references to important files? Your links might need to be more explicit or prominent.
* **Overreliance on certain sections:** If Claude repeatedly reads the same file, consider whether that content should be in the main `SKILL.md` instead.
* **Ignored content:** If Claude never accesses a bundled file, it might be unnecessary or poorly signaled in the main instructions.

Iterate based on these observations rather than assumptions. The `name` and `description` in your Skill’s metadata are particularly critical. Claude uses these when determining whether to trigger the Skill in response to the current task. Make sure they clearly describe what the Skill does and when it should be used.
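
Overreliance and ignored content are easier to spot if you tally file reads across test sessions. The following is a minimal sketch, assuming you note by hand (or export) the paths Claude read in each session as a list of strings. The `summarize_reads` helper, its input shape, and the `0.8` threshold are hypothetical and aren’t part of any Skills tooling.

```python
from collections import Counter

# Assumption: a file read in 80% or more of sessions is a candidate for
# moving into SKILL.md. Tune this to the number of sessions you observe.
HEAVY_USE_SHARE = 0.8


def summarize_reads(bundled_files, sessions):
    """Hypothetical helper: report never-read and almost-always-read files."""
    # Count each file at most once per session
    reads = Counter(path for session in sessions for path in set(session))
    total = len(sessions)
    ignored = sorted(path for path in bundled_files if reads[path] == 0)
    overused = sorted(
        path
        for path in bundled_files
        if path != "SKILL.md" and total and reads[path] / total >= HEAVY_USE_SHARE
    )
    return {"ignored": ignored, "overused": overused}


files = ["SKILL.md", "reference/finance.md", "reference/sales.md", "reference/product.md"]
sessions = [
    ["SKILL.md", "reference/finance.md"],
    ["SKILL.md", "reference/finance.md", "reference/sales.md"],
]
print(summarize_reads(files, sessions))
# {'ignored': ['reference/product.md'], 'overused': ['reference/finance.md']}
```

Treat the output as a prompt for review: a file that no session read might still matter for requests you haven’t tested yet.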

## Anti-patterns to avoid

### Avoid Windows-style paths

Always use forward slashes in file paths, even on Windows:

* ✓ **Good:** `scripts/helper.py`, `reference/guide.md`
* ✗ **Avoid:** `scripts\helper.py`, `reference\guide.md`

Unix-style paths work across all platforms, whereas Windows-style paths cause errors on Unix systems.
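
One way to catch these before sharing a Skill is a small lint pass. This sketch assumes paths appear in inline code spans, as in the examples in this guide. The `find_backslash_paths` function is a hypothetical name used for illustration.

```python
import re

CODE_SPAN = re.compile(r"`([^`\n]+)`")
# A backslash between two path characters, as in scripts\helper.py
BACKSLASH_PATH = re.compile(r"[\w.]\\[\w.]")


def find_backslash_paths(markdown):
    """Hypothetical helper: return (line number, path, suggested fix) tuples."""
    findings = []
    for number, line in enumerate(markdown.splitlines(), start=1):
        for span in CODE_SPAN.findall(line):
            if BACKSLASH_PATH.search(span):
                findings.append((number, span, span.replace("\\", "/")))
    return findings


text = "Run `scripts\\helper.py`, then read `reference/guide.md`."
for number, found, fix in find_backslash_paths(text):
    print(f"Line {number}: use {fix} instead of {found}")
```

The pattern also matches escape sequences such as `a\nb`, so review each finding rather than applying the fixes automatically.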

### Avoid offering too many options

Don’t present multiple approaches unless necessary:

````markdown
**Bad example: Too many choices** (confusing):
"You can use pypdf, or pdfplumber, or PyMuPDF, or pdf2image, or..."

**Good example: Provide a default** (with escape hatch):
"Use pdfplumber for text extraction:
```python
import pdfplumber
```

For scanned PDFs requiring OCR, use pdf2image with pytesseract instead."
````

## Advanced: Skills with executable code

The following sections focus on Skills that include executable scripts. If your Skill uses only markdown instructions, skip to [Checklist for effective Skills](https://platform.claude.com/docs/en/agents-and-tools/agent-skills/best-practices#checklist-for-effective-skills).

### Solve, don’t defer

When writing scripts for Skills, handle error conditions rather than deferring to Claude.

**Good example: Handle errors explicitly:**

```python
def process_file(path):
    """Process a file, creating it if it doesn't exist."""
    try:
        with open(path) as f:
            return f.read()
    except FileNotFoundError:
        # Create file with default content instead of failing
        print(f"File {path} not found, creating default")
        with open(path, "w") as f:
            f.write("")
        return ""
    except PermissionError:
        # Provide alternative instead of failing
        print(f"Cannot access {path}, using default")
        return ""
```

**Bad example: Defer to Claude:**

```python
def process_file(path):
    # Just fail and let Claude figure it out
    return open(path).read()
```

Also justify and document configuration parameters to avoid “voodoo constants” (Ousterhout’s law), that is, values with no stated rationale. If you don’t know the right value, how will Claude determine it?

**Good example: Self-documenting:**

```python
# HTTP requests typically complete well within 30 seconds
# The extra margin accounts for slow connections
REQUEST_TIMEOUT = 30

# Three retries balance reliability against speed
# Most intermittent failures resolve by the second retry
MAX_RETRIES = 3
```

**Bad example: Magic numbers:**

```python
TIMEOUT = 47  # Why 47?
RETRIES = 5  # Why 5?
```
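
Documented constants and explicit error handling work together: the script absorbs transient failures and reports a specific error only when it runs out of options. This is a minimal sketch that reuses `MAX_RETRIES`. The `call_with_retries` helper, the `BASE_DELAY_SECONDS` value, the exponential backoff, and the choice of retryable exceptions are assumptions.

```python
import time

# Most intermittent failures resolve by the second retry
MAX_RETRIES = 3

# Assumption: doubling from 1 second waits 1 + 2 + 4 = 7 seconds in total,
# which is short enough for an interactive task
BASE_DELAY_SECONDS = 1.0


def call_with_retries(operation, sleep=time.sleep):
    """Hypothetical helper: run operation, retrying transient network errors."""
    # One initial attempt plus MAX_RETRIES retries
    for attempt in range(MAX_RETRIES + 1):
        try:
            return operation()
        except (TimeoutError, ConnectionError) as exc:
            if attempt == MAX_RETRIES:
                raise RuntimeError(
                    f"Gave up after {MAX_RETRIES} retries. Last error: {exc!r}"
                ) from exc
            sleep(BASE_DELAY_SECONDS * 2**attempt)
```

Because each value carries its reasoning, Claude can tell whether changing it is safe for the task at hand.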

### Provide utility scripts

Even when Claude could write a script itself, bundling a pre-made one has advantages.

**Benefits of utility scripts:**

* Are more reliable than generated code
* Save tokens (no need to include code in context)
* Save time (no code generation required)
* Ensure consistency across uses

<Frame>
  ![Bundling executable scripts alongside instruction files](https://platform.claude.com/docs/images/agent-skills-executable-scripts.svg)

  * Bundling executable scripts
  * Files
    * pdf/forms.md
      * Contents of the file
        * If you need to fill out a PDF form, first check to see if the PDF has fillable form fields. Run this script from this file's directory: `python scripts/check_fillable_fields <file.pdf>`, and depending on the result go to either the "Fillable fields" or "Non-fillable fields" and follow those instructions.
        * `# Fillable fields`
        * If the PDF has fillable form fields:
          * Run this script from this file's directory: `python ./extract_fields.py <input.pdf> <fields.json>`.
        * ...
      * The highlighted path `./extract_fields.py` refers to the file `pdf/extract_fields.py`
    * pdf/extract\_fields.py
      * Contents of the file
        * `from pypdf import PdfReader`
        * `def write_field_info(pdf_path: str, output_path: str):`
          * `"""Extract form fields from PDF and store as JSON."""`
          * `reader = PdfReader(pdf_path)`
          * `fields = get_fields(reader)`
          * `with open(output_path, "w") as f:`
            * `json.dump(fields, f)`
        * `# ... omitted ...`
        * `if __name__ == "__main__":`
          * `if len(sys.argv) != 3:`
            * `print(f"Usage: python {sys.argv[0]} <pdf_path> <output_json_path>")`
            * `sys.exit(1)`
          * `write_field_info(sys.argv[1], sys.argv[2])`
</Frame>

The preceding diagram shows how executable scripts work alongside instruction files. The instruction file (`forms.md`) references the script, and Claude can run it without loading its contents into context.

**Important distinction:** Make clear in your instructions whether Claude should:

* **Run the script** (most common): “Run `analyze_form.py` to extract fields”
* **Read it as reference** (for complex logic): “See `analyze_form.py` for the field extraction algorithm”

For most utility scripts, execution is preferred because it’s more reliable and efficient. See the following [Runtime environment](https://platform.claude.com/docs/en/agents-and-tools/agent-skills/best-practices#runtime-environment) section for details on how script execution works.

**Example:**

````markdown
## Utility scripts

**analyze_form.py**: Extract all form fields from PDF

```bash
python scripts/analyze_form.py input.pdf > fields.json
```

Output format:
```json
{
  "field_name": {"type": "text", "x": 100, "y": 200},
  "signature": {"type": "sig", "x": 150, "y": 500}
}
```

**validate_boxes.py**: Check for overlapping bounding boxes

```bash
python scripts/validate_boxes.py fields.json
# Returns: "OK" or lists conflicts
```

**fill_form.py**: Apply field values to PDF

```bash
python scripts/fill_form.py input.pdf fields.json output.pdf
```
````

### Use visual analysis

When inputs can be rendered as images, have Claude analyze them:

````markdown
## Form layout analysis

1. Convert PDF to images:
   ```bash
   python scripts/pdf_to_images.py form.pdf
   ```

2. Analyze each page image to identify form fields
3. Claude can see field locations and types visually
````

<Note>
  In this example, you’d need to write the `pdf_to_images.py` script.
</Note>

Claude’s vision capabilities let it analyze layout and structure, such as where fields sit on a page, that plain text extraction can lose.
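
As a starting point for `pdf_to_images.py`, the following sketch uses the `pdf2image` package, which also needs Poppler installed on the system. The output naming scheme, the function names, and the DPI value are assumptions for illustration.

```python
from pathlib import Path

# Assumption: 150 DPI keeps form labels legible without producing large files
DPI = 150


def page_image_path(pdf_path, page_number):
    """Hypothetical naming scheme: form.pdf, page 1 -> form_page_001.png."""
    pdf = Path(pdf_path)
    return pdf.with_name(f"{pdf.stem}_page_{page_number:03d}.png")


def pdf_to_images(pdf_path):
    """Render each page to a PNG next to the PDF and return the paths."""
    try:
        from pdf2image import convert_from_path
    except ImportError as exc:
        raise RuntimeError("Missing dependency: install pdf2image and Poppler") from exc

    paths = []
    for number, image in enumerate(convert_from_path(pdf_path, dpi=DPI), start=1):
        path = page_image_path(pdf_path, number)
        image.save(path, "PNG")
        print(path)  # Print each path so Claude knows which files to open
        paths.append(path)
    return paths
```

Zero-padded page numbers keep the images in page order when Claude lists the directory.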

### Create verifiable intermediate outputs

When Claude performs complex, open-ended tasks, it can make mistakes. The “plan-validate-execute” pattern catches errors early by having Claude first create a plan in a structured format, then validate that plan with a script before executing it.

**Example:** Imagine asking Claude to update 50 form fields in a PDF based on a spreadsheet. Without validation, Claude might reference non-existent fields, create conflicting values, miss required fields, or apply updates incorrectly.

**Solution:** Use the workflow pattern shown earlier (PDF form filling), but add an intermediate `changes.json` file that gets validated before applying changes. The workflow becomes: analyze → **create plan file** → **validate plan** → execute → verify.

**Why this pattern works:**

* **Catches errors early:** Validation finds problems before changes are applied.
* **Machine-verifiable:** Scripts provide objective verification.
* **Reversible planning:** Claude can iterate on the plan without touching originals.
* **Clear debugging:** Error messages point to specific problems.

**When to use:** Batch operations, destructive changes, complex validation rules, high-stakes operations.

**Implementation tip:** Make validation scripts verbose with specific error messages such as “Field ‘signature\_date’ not found. Available fields: customer\_name, order\_total, signature\_date\_signed” to help Claude fix issues.
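
The validation step might look like the following sketch. It assumes `changes.json` holds a list of objects with `field` and `value` keys. That shape and the `validate_plan` name are hypothetical, so adapt them to your own plan format.

```python
import json


def validate_plan(changes, available, required):
    """Hypothetical validator: return a list of specific error messages."""
    errors = []
    planned = {}
    for change in changes:
        # Assumption: each change has "field" and "value" keys
        name, value = change["field"], change["value"]
        if name not in available:
            options = ", ".join(sorted(available))
            errors.append(f"Field '{name}' not found. Available fields: {options}")
        elif name in planned and planned[name] != value:
            errors.append(
                f"Field '{name}' has conflicting values: {planned[name]!r} and {value!r}"
            )
        else:
            planned[name] = value
    for name in sorted(set(required) - set(planned)):
        errors.append(f"Required field '{name}' has no value")
    return errors


available = {"customer_name", "order_total", "signature_date_signed"}
plan = json.loads('[{"field": "signature_date", "value": "2025-01-01"}]')
for error in validate_plan(plan, available, required={"customer_name"}):
    print(error)
# Field 'signature_date' not found. Available fields: customer_name, order_total, signature_date_signed
# Required field 'customer_name' has no value
```

The validator collects every error instead of stopping at the first one, so Claude can fix the whole plan in a single pass. Proceed to the execute step only when the list is empty.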

### Package dependencies

Skills run in the code execution environment with platform-specific limitations:

* **claude.ai:** Can install packages from npm and PyPI and pull from GitHub repositories
* **Claude API:** Has no network access and no runtime package installation

List required packages in your `SKILL.md` and verify they’re available in the [Code execution tool](https://platform.claude.com/docs/en/agents-and-tools/tool-use/code-execution-tool) documentation.
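
Because installation isn’t possible on every platform, a script can check its dependencies up front and name what is missing. This is a minimal sketch using the standard library. The `missing_packages` helper and the contents of `REQUIRED` are assumptions.

```python
from importlib.util import find_spec

# Hypothetical requirements: package name -> top-level module name.
# The two can differ, so list both.
REQUIRED = {"pypdf": "pypdf", "pdfplumber": "pdfplumber"}


def missing_packages(required):
    """Return the package names whose top-level module can't be found."""
    # find_spec locates a top-level module without importing it
    return sorted(pkg for pkg, module in required.items() if find_spec(module) is None)


missing = missing_packages(REQUIRED)
if missing:
    print(f"Missing packages: {', '.join(missing)}")
```

Running a check like this at the start of a workflow surfaces a missing package before any files are changed.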

### Runtime environment

Skills run in a code execution environment where Claude has filesystem access and can run bash commands and code. For the conceptual explanation of this architecture, see [The Skills architecture](https://platform.claude.com/docs/en/agents-and-tools/agent-skills/overview#the-skills-architecture) in the overview.

**How Claude accesses Skills:**

1. **Metadata pre-loaded:** At startup, the name and description from all Skills’ YAML frontmatter are loaded into the system prompt.
2. **Files read on demand:** Claude uses bash to read `SKILL.md` and other files from the filesystem when needed.
3. **Scripts run efficiently:** Utility scripts can be run through bash without loading their full contents into context. Only the script’s output consumes tokens.
4. **No context penalty for large files:** Reference files, data, and documentation don’t consume context tokens until they’re read.

**How this affects your authoring:**

* **File paths matter:** Claude navigates your Skill directory by file path. Use forward slashes (`reference/guide.md`), not backslashes.

* **Name files descriptively:** Use names that indicate content: `form_validation_rules.md`, not `doc2.md`.

* **Organize for discovery:** Structure directories by domain or feature.

  * Good: `reference/finance.md`, `reference/sales.md`
  * Bad: `docs/file1.md`, `docs/file2.md`

* **Bundle comprehensive resources:** Include complete API docs, extensive examples, and large datasets. These incur no context penalty until accessed.

* **Prefer scripts for deterministic operations:** Write `validate_form.py` rather than asking Claude to generate validation code.

* **Make execution intent clear:**

  * “Run `analyze_form.py` to extract fields” (execute)
  * “See `analyze_form.py` for the extraction algorithm” (read as reference)

* **Test file access patterns:** Verify Claude can navigate your directory structure by testing with real requests.

**Example:**

* `bigquery-skill/`

  * `SKILL.md` (overview, points to reference files)

  * `reference/`

    * `finance.md` (revenue metrics)
    * `sales.md` (pipeline data)
    * `product.md` (usage analytics)

When the user asks about revenue, Claude reads `SKILL.md`, finds the reference to `reference/finance.md`, and calls bash to read just that file. The `sales.md` and `product.md` files remain on the filesystem, consuming zero context tokens until needed. This filesystem-based model is what makes progressive disclosure possible. Claude can navigate and selectively load exactly what each task requires.
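
This flow depends on `SKILL.md` pointing to files that exist. As a rough static check for a layout like `bigquery-skill/`, the following sketch compares the paths mentioned in `SKILL.md` with the files on disk. It assumes paths are written relative to the Skill root and end in `.md` or `.py`. The `check_references` name is hypothetical.

```python
import re
from pathlib import Path

# Assumption: bundled files end in .md or .py. URLs ending in these
# extensions also match and show up as false positives.
REFERENCE = re.compile(r"[\w./-]+\.(?:md|py)\b")


def check_references(skill_dir):
    """Hypothetical helper: report broken references and unreferenced files."""
    root = Path(skill_dir)
    text = (root / "SKILL.md").read_text(encoding="utf-8")
    mentioned = {match.removeprefix("./") for match in REFERENCE.findall(text)}
    on_disk = {
        path.relative_to(root).as_posix()
        for path in root.rglob("*")
        if path.is_file() and path.suffix in {".md", ".py"}
    }
    # SKILL.md is the entry point, so it doesn't need a reference
    mentioned.discard("SKILL.md")
    on_disk.discard("SKILL.md")
    return {
        "broken": sorted(mentioned - on_disk),
        "unreferenced": sorted(on_disk - mentioned),
    }
```

A static check like this complements testing with real requests but doesn’t replace it: it confirms that a path resolves, not that Claude chooses to follow it.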

For complete details on the technical architecture, see [How Skills work](https://platform.claude.com/docs/en/agents-and-tools/agent-skills/overview#how-skills-work) in the Skills overview.

### MCP tool references

If your Skill uses MCP (Model Context Protocol) tools, always use fully qualified tool names to avoid “tool not found” errors.

**Format:** `ServerName:tool_name`

**Example:**

```markdown
Use the BigQuery:bigquery_schema tool to retrieve table schemas.
Use the GitHub:create_issue tool to create issues.
```

Where:

* `BigQuery` and `GitHub` are MCP server names
* `bigquery_schema` and `create_issue` are the tool names within those servers

Without the server prefix, Claude might fail to locate the tool, especially when multiple MCP servers are available.
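
If you know which tools your Skill calls, you can scan the instructions for names that lack a prefix. This is a minimal sketch that reuses the two tools from the example. The `find_unqualified_tools` helper and the tool-to-server mapping format are assumptions.

```python
import re

# Hypothetical mapping: tool name -> MCP server name
TOOLS = {"bigquery_schema": "BigQuery", "create_issue": "GitHub"}


def find_unqualified_tools(text, tools):
    """Return the qualified name of each tool mentioned without a prefix."""
    suggestions = []
    for tool, server in tools.items():
        # Match the whole tool name only when no colon precedes it
        if re.search(rf"(?<![\w:]){re.escape(tool)}\b", text):
            suggestions.append(f"{server}:{tool}")
    return suggestions


text = "Use BigQuery:bigquery_schema first, then call create_issue."
print(find_unqualified_tools(text, TOOLS))
# ['GitHub:create_issue']
```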

### Avoid assuming tools are installed

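Don’t assume packages are available. Name each dependency and how to install it, keeping in mind that the Claude API has no runtime package installation: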

````markdown
**Bad example: Assumes installation**:
"Use the pdf library to process the file."

**Good example: Explicit about dependencies**:
"Install required package: `pip install pypdf`

Then use it:"
```python
from pypdf import PdfReader
reader = PdfReader("file.pdf")
```
````

## Technical notes

### YAML frontmatter requirements

The `SKILL.md` frontmatter requires `name` and `description` fields with specific validation rules:

* `name`: Maximum 64 characters, lowercase letters/numbers/hyphens only, no XML tags, no reserved words
* `description`: Maximum 1,024 characters, non-empty, no XML tags

See [Skill structure](https://platform.claude.com/docs/en/agents-and-tools/agent-skills/overview#skill-structure) in Agent Skills for complete structure details.
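
You can approximate these rules locally before uploading. The following sketch assumes the frontmatter is already parsed into two strings. The `check_frontmatter` name and the XML-tag pattern are assumptions, and you pass in the reserved words yourself. The platform’s own validation remains the authority.

```python
import re

MAX_NAME_LENGTH = 64
MAX_DESCRIPTION_LENGTH = 1024
NAME_PATTERN = re.compile(r"[a-z0-9-]+")
# Assumption: a rough approximation of "XML tag"
XML_TAG = re.compile(r"</?[A-Za-z][^>]*>")


def check_frontmatter(name, description, reserved_words=()):
    """Hypothetical helper: return a list of rule violations."""
    errors = []
    if len(name) > MAX_NAME_LENGTH:
        errors.append(f"name exceeds {MAX_NAME_LENGTH} characters")
    # The character rule also excludes XML tags, since < and > aren't allowed
    if not NAME_PATTERN.fullmatch(name):
        errors.append("name must use only lowercase letters, numbers, and hyphens")
    for word in reserved_words:
        if word in name:
            errors.append(f"name contains reserved word '{word}'")
    if not description.strip():
        errors.append("description is empty")
    if len(description) > MAX_DESCRIPTION_LENGTH:
        errors.append(f"description exceeds {MAX_DESCRIPTION_LENGTH} characters")
    if XML_TAG.search(description):
        errors.append("description contains an XML tag")
    return errors


print(check_frontmatter("PDF_Tools", "Fills <b>PDF</b> forms."))
# ['name must use only lowercase letters, numbers, and hyphens', 'description contains an XML tag']
```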

### Token budgets

Keep the `SKILL.md` body under 500 lines for optimal performance. If your content exceeds this, split it into separate files using the progressive disclosure patterns described earlier. For architectural details, see [How Skills work](https://platform.claude.com/docs/en/agents-and-tools/agent-skills/overview#how-skills-work).
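
The limit applies to the body, so a check needs to skip the frontmatter first. This is a minimal sketch, assuming the frontmatter is delimited by `---` lines at the top of the file. The function names are hypothetical.

```python
MAX_BODY_LINES = 500  # The body should stay under this count


def count_body_lines(skill_md):
    """Hypothetical helper: count the lines after the YAML frontmatter."""
    lines = [line.rstrip() for line in skill_md.splitlines()]
    # Assumption: frontmatter opens on line 1 and closes at the next "---"
    if lines and lines[0] == "---" and "---" in lines[1:]:
        closing = lines.index("---", 1)
        lines = lines[closing + 1:]
    return len(lines)


def within_budget(skill_md):
    """Return True when the body is under the line limit."""
    return count_body_lines(skill_md) < MAX_BODY_LINES


sample = "---\nname: pdf-tools\ndescription: Fills PDF forms.\n---\n# PDF tools\nUse pdfplumber.\n"
print(count_body_lines(sample), within_budget(sample))
# 2 True
```

Line count is only a proxy for token cost, so very long lines can still make a short file expensive.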

## Checklist for effective Skills

Before sharing a Skill, verify:

### Core quality

* [ ] Description is specific and includes key terms
* [ ] Description includes both what the Skill does and when to use it
* [ ] `SKILL.md` body is under 500 lines
* [ ] Additional details are in separate files (if needed)
* [ ] No time-sensitive information (or it’s confined to an “old patterns” section)
* [ ] Consistent terminology throughout
* [ ] Examples are concrete, not abstract
* [ ] File references are one level deep
* [ ] Progressive disclosure used appropriately
* [ ] Workflows have clear steps

### Code and scripts

* [ ] Scripts solve problems rather than defer to Claude
* [ ] Error handling is explicit and helpful
* [ ] No “voodoo constants” (all values justified)
* [ ] Required packages listed in instructions and verified as available
* [ ] Scripts have clear documentation
* [ ] No Windows-style paths (all forward slashes)
* [ ] Validation/verification steps for critical operations
* [ ] Feedback loops included for quality-critical tasks

### Testing

* [ ] At least three evaluations created
* [ ] Tested with Haiku, Sonnet, and Opus
* [ ] Tested with real usage scenarios
* [ ] Team feedback incorporated (if applicable)

## Next steps

<CardGroup cols={2}>
  <Card title="Get started with Agent Skills" icon="rocket" href="https://platform.claude.com/docs/en/agents-and-tools/agent-skills/quickstart">
    Create your first Skill
  </Card>

  <Card title="Use Skills in Claude Code" icon="terminal" href="https://code.claude.com/docs/en/skills">
    Create and manage Skills in Claude Code
  </Card>

  <Card title="Use Skills with the API" icon="code" href="https://platform.claude.com/docs/en/build-with-claude/skills-guide">
    Upload and use Skills programmatically
  </Card>
</CardGroup>