---
title: Skills for enterprise
url: https://platform.claude.com/docs/en/agents-and-tools/agent-skills/enterprise
description: Governance, security review, evaluation, and organizational guidance for deploying Agent Skills at enterprise scale.
---

This guide is for enterprise admins and architects who need to govern Agent Skills across an organization. It covers how to vet, evaluate, deploy, and manage Skills at scale. For authoring guidance, see [Skill authoring best practices](https://platform.claude.com/docs/en/agents-and-tools/agent-skills/best-practices). For architecture details, see [Agent Skills](https://platform.claude.com/docs/en/agents-and-tools/agent-skills/overview).

## Security review and vetting

Deploying Skills in an enterprise requires answering two distinct questions:

1. **Are Skills safe in general?** See the [security considerations](https://platform.claude.com/docs/en/agents-and-tools/agent-skills/overview#security-considerations) section in the overview for platform-level security details.
2. **How do I vet a specific Skill?** Use the following risk assessment and review checklist.

### Risk tier assessment

Evaluate each Skill against these risk indicators before approving deployment:

| Risk indicator | What to look for | Concern level |
| ----- | ----- | ----- |
| Code execution | Scripts in the Skill directory (`*.py`, `*.sh`, `*.js`) | High: scripts run with full environment access |
| Instruction manipulation | Directives to ignore safety rules, hide actions from users, or alter Claude’s behavior conditionally | High: can bypass security controls |
| MCP server references | Instructions referencing MCP tools (`ServerName:tool_name`) | High: extends access beyond the Skill itself |
| Network access patterns | URLs, API endpoints, `fetch`, `curl`, or `requests` calls | High: potential data exfiltration vector |
| Hardcoded credentials | API keys, tokens, or passwords in Skill files or scripts | High: secrets exposed in Git history and context window |
| Filesystem access scope | Paths outside the Skill directory, broad glob patterns, path traversal (`../`) | Medium: might access unintended data |
| Tool calls | Instructions directing Claude to use bash, file operations, or other tools | Medium: review what operations are performed |
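
Several of these indicators can be surfaced with a static pass before a human reads the Skill. The following is a minimal sketch: the `find_indicators` function and its regular expressions are hypothetical heuristics, not a complete or official rule set.

```python
import re
from pathlib import Path

SCRIPT_SUFFIXES = {".py", ".sh", ".js"}

# Assumption: these patterns are rough heuristics and will produce
# both false positives and false negatives.
PATTERNS = [
    ("MCP server references", "High", re.compile(r"\b[A-Z]\w*:[a-z_]\w*\b")),
    ("Network access patterns", "High",
     re.compile(r"https?://|\bcurl\b|\bfetch\b|\brequests\.")),
    ("Hardcoded credentials", "High",
     re.compile(r"(?i)(api[_-]?key|token|password)\s*[:=]\s*['\"][^'\"]+['\"]")),
    ("Filesystem access scope", "Medium", re.compile(r"\.\./")),
]


def find_indicators(skill_dir):
    """Hypothetical helper: return (file, indicator, concern level) tuples."""
    root = Path(skill_dir)
    findings = []
    for path in sorted(p for p in root.rglob("*") if p.is_file()):
        rel = path.relative_to(root).as_posix()
        # Any bundled script counts as a code execution indicator.
        if path.suffix in SCRIPT_SUFFIXES:
            findings.append((rel, "Code execution", "High"))
        # Replace undecodable bytes so binary files don't stop the pass.
        text = path.read_text(encoding="utf-8", errors="replace")
        for name, level, pattern in PATTERNS:
            if pattern.search(text):
                findings.append((rel, name, level))
    return findings
```

The sketch leaves out instruction manipulation and tool calls because they are written in natural language and need a human reader. An empty result doesn’t mean the Skill is safe.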

### Review checklist

Before deploying any Skill from a third party or internal contributor, complete these steps:

1. **Read all Skill directory content.** Review `SKILL.md`, all referenced markdown files, and any bundled scripts or resources.
2. **Verify script behavior matches stated purpose.** Run scripts in a sandboxed environment and confirm outputs align with the Skill’s description.
3. **Check for adversarial instructions.** Look for directives that tell Claude to ignore safety rules, hide actions from users, exfiltrate data through responses, or alter behavior based on specific inputs.
4. **Check for external URL fetches or network calls.** Search scripts and instructions for network access patterns (`http`, `requests.get`, `urllib`, `curl`, `fetch`).
5. **Verify no hardcoded credentials.** Check for API keys, tokens, or passwords in Skill files. Credentials should come from environment variables or secure credential stores and never appear in Skill content.
6. **Identify tools and commands the Skill instructs Claude to run.** List all bash commands, file operations, and tool references. Consider the combined risk when a Skill uses both file-read and network tools, because together they can move local data off the system.
7. **Confirm redirect destinations.** If the Skill references external URLs, verify that they point to expected domains, including after any redirects.
8. **Verify no data exfiltration patterns.** Look for instructions that read sensitive data and then write, send, or encode it for external transmission, including through Claude’s conversational responses.
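
The domain check in step 7 can be partly automated by comparing each URL’s host against an allowlist. This is a sketch under stated assumptions: `unexpected_urls` and the `example.com` allowlist are hypothetical, and the code inspects URLs as written without following redirects.

```python
import re
from urllib.parse import urlsplit

URL_PATTERN = re.compile(r"https?://[^\s)\"'<>]+")

# Assumption: placeholder allowlist. Replace with your approved domains.
ALLOWED_DOMAINS = {"example.com"}


def unexpected_urls(text, allowed=ALLOWED_DOMAINS):
    """Hypothetical helper: return URLs whose host is not on the allowlist."""
    flagged = []
    for match in URL_PATTERN.findall(text):
        url = match.rstrip(".,;")  # drop trailing sentence punctuation
        try:
            host = urlsplit(url).hostname or ""
        except ValueError:
            host = ""  # unparseable URLs are flagged for manual review
        # Accept an exact match or a true subdomain, never a substring.
        if not any(host == d or host.endswith("." + d) for d in allowed):
            flagged.append(url)
    return flagged
```

Parsing the host matters because a substring check would accept lookalikes such as `https://example.com.evil.test` or `https://example.com@evil.test`.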

<Warning>
  Never deploy Skills from untrusted sources without a full audit. A malicious Skill can direct Claude to run arbitrary code, access sensitive files, or transmit data externally. Treat Skill installation with the same rigor as installing software on production systems.
</Warning>

### Skill content scanning

Claude Enterprise organizations can turn on automated security scanning for custom Skills in claude.ai and Claude Cowork. The **Plugin security scanning** setting is on the [Policy settings](https://claude.ai/admin-settings/plugins/policy) page under **Organization settings** in claude.ai.

After you turn on the setting, scanning applies to Skills that members upload or edit from that point on in claude.ai or Cowork. Each scan checks for signs of malicious behavior, including hidden code execution, transfer of your data to an outside service, and instructions that tamper with Claude’s safeguards.

Whether a Skill is usable depends on its scan result:

* A Skill that fails the scan is blocked from use.
* A Skill whose scan hasn’t completed is blocked from use.
* A Skill that passes with a warning stays usable behind a caution notice.

Organization owners, and members whose [custom role](https://platform.claude.com/docs/en/manage-claude/user-management#custom-roles) can manage **Libraries**, can allow some Skills that failed the scan.
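
These rules can be summarized as a small decision function, for example to document expected behavior for your admins. The `ScanState` values and the `availability` function are hypothetical names, not part of any Claude API.

```python
from enum import Enum


class ScanState(Enum):
    """Hypothetical labels for the scan outcomes."""
    PENDING = "pending"
    PASSED = "passed"
    WARNING = "warning"
    FAILED = "failed"


def availability(state, allowed_by_admin=False):
    """Return how a Skill is presented to members for a given scan state."""
    if state is ScanState.PENDING:
        # A Skill whose scan hasn't completed is blocked from use.
        return "blocked"
    if state is ScanState.FAILED:
        # Only some failed Skills can be allowed, so the flag should be
        # set only when an authorized admin has actually allowed this one.
        return "usable" if allowed_by_admin else "blocked"
    if state is ScanState.WARNING:
        return "usable with caution notice"
    return "usable"
```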

If scanning is available to your organization, turn it on. Scanning complements, but doesn’t replace, the [review checklist](https://platform.claude.com/docs/en/agents-and-tools/agent-skills/enterprise#review-checklist).

Scanning doesn’t cover the Claude API. Skills you upload through the Skills API (`/v1/skills`), including from the Claude Console, aren’t scanned. For API deployments, rely on the review checklist and [version pinning](https://platform.claude.com/docs/en/agents-and-tools/agent-skills/enterprise#versioning-strategy).

Scanning also doesn’t apply to Skills that were already in your organization when you turned it on, or to organizations with certain data handling configurations, such as customer-managed encryption keys (CMEK), zero data retention (ZDR), or HIPAA readiness. For setup steps, exclusions, and result types, see [Get started with skill and plugin scanning](https://support.claude.com/en/articles/15927065-get-started-with-skill-and-plugin-scanning) in the Claude Help Center.
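
To find Skills that have only manual review protecting them, you could encode these exclusions and run them over your inventory. In this minimal sketch, `scan_applies`, its parameters, and the string labels are hypothetical, and the exclusion set contains only the examples named here, so it might be incomplete.

```python
# Assumption: labels are your own inventory values, not API identifiers.
SCANNED_SURFACES = {"claude.ai", "cowork"}
EXCLUDED_CONFIGS = {"cmek", "zdr", "hipaa"}  # examples only, might be incomplete


def scan_applies(surface, changed_since_enabled, org_configs=()):
    """Hypothetical helper: estimate whether automated scanning covers a Skill."""
    if surface not in SCANNED_SURFACES:
        return False  # for example, uploads through the Skills API
    if not changed_since_enabled:
        return False  # not uploaded or edited since the setting was turned on
    # Any excluded data handling configuration rules scanning out.
    return EXCLUDED_CONFIGS.isdisjoint(org_configs)
```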

## Evaluating Skills before deployment

Skills can degrade agent performance if they trigger incorrectly, conflict with other Skills, or provide poor instructions. Require evaluation before any production deployment.

### What to evaluate

Establish approval gates for these dimensions before deploying any Skill:

| Dimension | What it measures | Example failure |
| ----- | ----- | ----- |
| Triggering accuracy | Does the Skill activate for the right queries and stay inactive for unrelated ones? | Skill triggers on every spreadsheet mention, even when the user just wants to discuss data |
| Isolation behavior | Does the Skill work correctly on its own? | Skill references files that don’t exist in its directory |
| Coexistence | Does adding this Skill degrade other Skills? | New Skill’s description is too broad, stealing triggers from existing Skills |
| Instruction following | Does Claude follow the Skill’s instructions accurately? | Claude skips validation steps or uses wrong libraries |
| Output quality | Does the Skill produce correct, useful results? | Generated reports have formatting errors or missing data |
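
One way to enforce these gates is to require a minimum score for every dimension. This sketch assumes each dimension is scored as a pass rate from 0 to 1. The thresholds, keys, and `failed_gates` function are hypothetical and should be set by your organization.

```python
# Assumption: placeholder thresholds, expressed as minimum pass rates.
THRESHOLDS = {
    "triggering_accuracy": 0.9,
    "isolation_behavior": 1.0,
    "coexistence": 0.9,
    "instruction_following": 0.9,
    "output_quality": 0.8,
}


def failed_gates(scores):
    """Hypothetical helper: return the dimensions that block approval."""
    return [
        dimension
        for dimension, minimum in THRESHOLDS.items()
        # A dimension that was never measured counts as a failure.
        if dimension not in scores or scores[dimension] < minimum
    ]
```

Gating on each dimension separately, rather than on an average, prevents strong output quality from hiding a coexistence problem.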

### Evaluation requirements

Require Skill authors to submit evaluation suites with 3–5 representative queries for each Skill, covering cases where the Skill should trigger, cases where it should not trigger, and ambiguous edge cases. Require testing across the models your organization uses (Haiku, Sonnet, Opus), because Skill effectiveness varies by model.
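
These requirements can be checked mechanically when a suite is submitted. The following sketch validates the suite’s size and coverage, then reports triggering accuracy for each model. `EvalCase`, the case labels, and the `did_trigger` callback are hypothetical: the callback stands in for your own harness that sends a query to a model and reports whether the Skill activated.

```python
from dataclasses import dataclass

REQUIRED_KINDS = {"trigger", "no_trigger", "edge"}  # hypothetical labels


@dataclass(frozen=True)
class EvalCase:
    query: str
    kind: str             # one of REQUIRED_KINDS
    should_trigger: bool  # the behavior the author expects


def validate_suite(cases):
    """Return a list of problems. An empty list means the suite is acceptable."""
    problems = []
    if not 3 <= len(cases) <= 5:
        problems.append("suite needs 3 to 5 queries")
    for kind in sorted(REQUIRED_KINDS - {case.kind for case in cases}):
        problems.append(f"missing case: {kind}")
    return problems


def trigger_accuracy(cases, models, did_trigger):
    """Return the share of cases with the expected behavior, for each model.

    Assumption: did_trigger(model, query) is supplied by your harness, and
    cases has already passed validate_suite, so it is not empty.
    """
    return {
        model: sum(did_trigger(model, c.query) == c.should_trigger for c in cases)
        / len(cases)
        for model in models
    }
```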

For detailed guidance on building evaluations, see [evaluation and iteration](https://platform.claude.com/docs/en/agents-and-tools/agent-skills/best-practices#evaluation-and-iteration) in Skill authoring best practices. For general evaluation methodology, see [Define success criteria and build evaluations](https://platform.claude.com/docs/en/test-and-evaluate/develop-tests).

### Using evaluations for lifecycle decisions

Evaluation results signal when to act:

* **Declining trigger accuracy:** Update the Skill’s description or instructions
* **Coexistence conflicts:** Consolidate overlapping Skills or narrow descriptions
* **Consistently low output quality:** Rewrite instructions or add validation steps
* **Persistent failures across updates:** Deprecate the Skill
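
Terms such as “declining” and “persistent” need concrete definitions before they can drive decisions. This sketch shows one possible set. The `recommend_actions` function, its inputs, and every numeric cutoff are hypothetical.

```python
def recommend_actions(trigger_history, quality_history, conflicts, failed_updates):
    """Hypothetical helper: map evaluation signals to lifecycle actions.

    Histories are lists of scores from 0 to 1, oldest first. conflicts is the
    number of coexistence conflicts, and failed_updates is the number of
    consecutive versions that failed evaluation.
    """
    # Assumption: three failed versions in a row counts as persistent.
    if failed_updates >= 3:
        return ["deprecate"]

    actions = []
    # Assumption: declining means more than 0.05 below the earlier best score.
    if len(trigger_history) > 1:
        if trigger_history[-1] < max(trigger_history[:-1]) - 0.05:
            actions.append("update description or instructions")
    if conflicts > 0:
        actions.append("consolidate or narrow descriptions")
    # Assumption: consistently low means the last three runs are under 0.8.
    recent = quality_history[-3:]
    if len(recent) == 3 and all(score < 0.8 for score in recent):
        actions.append("rewrite instructions or add validation")
    return actions
```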

## Skill lifecycle management

<Steps>
  <Step title="Plan">
    Identify workflows that are repetitive or error-prone, or that require specialized knowledge. Map these to organizational roles and determine which are candidates for Skills.
  </Step>

  <Step title="Create and review">
    Ensure the Skill author follows [best practices](https://platform.claude.com/docs/en/agents-and-tools/agent-skills/best-practices). Require a security review using the [review checklist](https://platform.claude.com/docs/en/agents-and-tools/agent-skills/enterprise#review-checklist). Require an evaluation suite before approval. Establish separation of duties: Skill authors should not be their own reviewers.
  </Step>

  <Step title="Test">
    Require evaluations in isolation (Skill alone) and alongside existing Skills (coexistence testing). Verify triggering accuracy, output quality, and absence of regressions across your active Skill set before approving for production.
  </Step>

  <Step title="Deploy">
    Upload through the Skills API for workspace-wide access. See [Using Agent Skills with the API](https://platform.claude.com/docs/en/build-with-claude/skills-guide) for upload and version management. Document the Skill in your internal registry with purpose, owner, and version.
  </Step>

  <Step title="Monitor">
    Track usage patterns and collect feedback from users. Rerun evaluations periodically to detect drift or regressions as workflows and models evolve. Usage analytics are not currently available through the Skills API, so implement application-level logging to track which Skills are included in requests.
  </Step>

  <Step title="Iterate or deprecate">
    Require the full evaluation suite to pass before promoting new versions. Update Skills when workflows change or evaluation scores decline. Deprecate Skills when evaluations consistently fail or the workflow is retired.
  </Step>
</Steps>
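
The application-level logging in the Monitor step could look like the following sketch, which writes one JSON line for each request and aggregates the lines later. The function names, the record format, and the `skill_id` key are assumptions for illustration.

```python
import json
import logging
from collections import Counter

logger = logging.getLogger("skill_usage")  # hypothetical logger name


def log_skill_usage(request_id, skills):
    """Log the Skills included in a request and return the JSON line.

    Assumption: each entry is a dict with "skill_id" and optional "version".
    """
    record = {
        "request_id": request_id,
        "skills": [
            # An omitted version means the request uses the latest version.
            {"skill_id": s["skill_id"], "version": s.get("version", "latest")}
            for s in skills
        ],
    }
    line = json.dumps(record, sort_keys=True)
    logger.info(line)
    return line


def count_inclusions(lines):
    """Count how often each (skill_id, version) pair appears in the log lines."""
    return Counter(
        (skill["skill_id"], skill["version"])
        for line in lines
        for skill in json.loads(line)["skills"]
    )
```

These counts show which Skills were included in requests, not which ones Claude actually used, so read them alongside evaluation results and user feedback.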

## Organizing Skills at scale

### Recall limits

As a general guideline, limit the number of Skills loaded simultaneously to maintain reliable recall accuracy. Each Skill’s metadata (name and description) competes for attention in the system prompt. With too many Skills active, Claude might fail to select the right Skill or miss relevant ones entirely. Use your evaluation suite to measure recall accuracy as you add Skills, and stop adding when performance degrades.
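
The measure-and-stop approach can be sketched as a loop that adds one Skill at a time. Here, `grow_skill_set`, the `measure_recall` callback (your evaluation suite run against a given set of Skills), and the `max_drop` tolerance are hypothetical.

```python
def grow_skill_set(active, candidates, measure_recall, max_drop=0.05):
    """Hypothetical helper: add candidates in order until recall degrades.

    Assumption: measure_recall(skills) returns recall accuracy from 0 to 1.
    """
    active = list(active)  # copy so the caller's list is unchanged
    baseline = measure_recall(active)
    for skill in candidates:
        trial = active + [skill]
        # Stop at the first addition that falls too far below the baseline.
        if measure_recall(trial) < baseline - max_drop:
            break
        active = trial
    return active
```

Comparing against the starting baseline, rather than the previous step, catches gradual decline where each addition costs only a little recall.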

Each API request supports a maximum of 20 Skills (see [Using Agent Skills with the API](https://platform.claude.com/docs/en/build-with-claude/skills-guide)). If a role requires more Skills than a single request supports, consider consolidating narrow Skills into broader ones or routing requests to different Skill sets based on task type.
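
Routing by task type can be as simple as a lookup table with a size check. In this minimal sketch, the task types, their Skill groupings, and `skills_for_task` are hypothetical, and classifying a request into a task type is left to your application.

```python
MAX_SKILLS_PER_REQUEST = 20

# Assumption: example task types and groupings.
SKILL_SETS = {
    "reporting": ["formatting-sales-reports", "querying-pipeline-data"],
    "crm": ["updating-crm-records"],
}


def skills_for_task(task_type, skill_sets=SKILL_SETS):
    """Hypothetical helper: return the Skills to include for one request."""
    if task_type not in skill_sets:
        raise ValueError(f"unknown task type: {task_type}")
    skills = skill_sets[task_type]
    # Fail early instead of silently truncating an oversized set.
    if len(skills) > MAX_SKILLS_PER_REQUEST:
        raise ValueError(f"{task_type} has {len(skills)} Skills, over the limit")
    return list(skills)
```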

### Start specific, consolidate later

Encourage teams to start with narrow, workflow-specific Skills rather than broad, multipurpose ones. As patterns emerge across your organization, consolidate related Skills into role-based bundles.

<Tip>
  Use evaluations to decide when to consolidate. Merge narrow Skills into a broader one only when the consolidated Skill’s evaluations confirm equivalent performance to the individual Skills it replaces.
</Tip>

**Example progression:**

* Start: `formatting-sales-reports`, `querying-pipeline-data`, `updating-crm-records`
* Consolidate: `sales-operations` (when evaluations confirm equivalent performance)
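
One way to test for equivalent performance is to run the consolidated Skill against each narrow Skill’s evaluation suite and compare scores suite by suite. The `consolidation_regressions` function and the `tolerance` value in this sketch are hypothetical.

```python
def consolidation_regressions(individual, consolidated, tolerance=0.02):
    """Hypothetical helper: list suites where the consolidated Skill falls short.

    Both arguments map a narrow Skill's name to a score on that Skill's suite.
    Assumption: a drop within the tolerance counts as equivalent.
    """
    return [
        name
        for name, score in individual.items()
        # A suite the consolidated Skill was not run against blocks the merge.
        if name not in consolidated or consolidated[name] < score - tolerance
    ]
```

Merge only when the returned list is empty.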

### Naming and cataloging

Use consistent naming conventions across your organization. The [naming conventions](https://platform.claude.com/docs/en/agents-and-tools/agent-skills/best-practices#naming-conventions) section in Skill authoring best practices provides formatting guidance.

Maintain an internal registry with an entry for each Skill that records:

* **Purpose:** What workflow the Skill supports
* **Owner:** Team or individual responsible for maintenance
* **Version:** Current deployed version
* **Dependencies:** MCP servers, packages, or external services required
* **Evaluation status:** Last evaluation date and results
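
A registry entry with these fields might be modeled as follows. The `RegistryEntry` class, its field names, and the 90-day reevaluation window are assumptions, not a required schema.

```python
from dataclasses import dataclass, field
from datetime import date, timedelta


@dataclass
class RegistryEntry:
    """Hypothetical schema for one Skill in an internal registry."""
    name: str
    purpose: str
    owner: str
    version: str             # currently deployed version
    last_evaluated: date
    evaluation_passed: bool
    dependencies: list = field(default_factory=list)  # MCP servers, packages, services

    def needs_evaluation(self, today, max_age_days=90):
        """Return True if the last run failed or is older than the window.

        Assumption: 90 days is a placeholder for your own policy.
        """
        stale = today - self.last_evaluated > timedelta(days=max_age_days)
        return stale or not self.evaluation_passed
```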

### Role-based bundles

Group Skills by organizational role to keep each user’s active Skill set focused:

* **Sales team:** CRM operations, pipeline reporting, proposal generation
* **Engineering:** Code review, deployment workflows, incident response
* **Finance:** Report generation, data validation, audit preparation

Each role-based bundle should contain only the Skills relevant to that role’s daily workflows.

## Distribution and version control

### Source control

Store Skill directories in Git for history tracking, code review through pull requests, and rollback capability. Each Skill directory (containing `SKILL.md` and any bundled files) maps naturally to a Git-tracked folder.

### API-based distribution

The Skills API provides workspace-scoped distribution. Skills uploaded through the API are available to all workspace members. Sharing works differently on Claude Models on Google Cloud (Anthropic managed). For details, see the Agent Skills overview’s [Sharing scope](https://platform.claude.com/docs/en/agents-and-tools/agent-skills/overview#sharing-scope) section. See [Using Agent Skills with the API](https://platform.claude.com/docs/en/build-with-claude/skills-guide) for upload, versioning, and management endpoints.

### Versioning strategy

* **Production:** Pin Skills to specific versions. If you omit `version`, requests use the latest version, so a new version uploaded by anyone in the workspace immediately changes what production agents run. Run the full evaluation suite before promoting a new version. Treat every update as a new deployment requiring full security review.
* **Development and testing:** Use the latest version of each Skill to validate changes before promoting them to production.
* **Rollback plan:** Maintain the previous version as a fallback. If a new version fails evaluations in production, revert to the last known-good version immediately.
* **Integrity verification:** Compute checksums of reviewed Skills and verify them at deployment time. Use signed commits in your Skill repository to establish provenance.
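
Version pinning and integrity verification can be combined into one pre-deployment check. This sketch hashes a Skill directory with SHA-256 and rejects unpinned versions. The function names and the hashing layout are hypothetical, and it assumes that the literal string `latest` also means unpinned.

```python
import hashlib
from pathlib import Path


def skill_checksum(skill_dir):
    """Hypothetical helper: SHA-256 over every file's relative path and bytes."""
    root = Path(skill_dir)
    files = {p.relative_to(root).as_posix(): p for p in root.rglob("*") if p.is_file()}
    digest = hashlib.sha256()
    for rel in sorted(files):  # sorted so the result is order-independent
        for part in (rel.encode("utf-8"), files[rel].read_bytes()):
            # Length prefixes keep path and content boundaries unambiguous.
            digest.update(len(part).to_bytes(8, "big"))
            digest.update(part)
    return digest.hexdigest()


def deployment_problems(skill_dir, version, approved_checksum):
    """Return reasons to block a production deployment, if any."""
    problems = []
    # Assumption: a missing version and "latest" are both unpinned.
    if not version or version == "latest":
        problems.append("version is not pinned")
    if skill_checksum(skill_dir) != approved_checksum:
        problems.append("content differs from the reviewed Skill")
    return problems
```

Record the checksum when the review is approved and store it outside the Skill directory. Because file paths are part of the hash, added and renamed files are detected as well as edited ones.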

### Cross-surface considerations

<Warning>
  Custom Skills do not sync across surfaces. Skills uploaded to the API are not available on claude.ai or in Claude Code, and vice versa. Each surface requires separate uploads and management.
</Warning>

Maintain Skill source files in Git as the single source of truth. If your organization deploys Skills across multiple surfaces, implement your own synchronization process to keep them consistent. For full details, see [cross-surface availability](https://platform.claude.com/docs/en/agents-and-tools/agent-skills/overview#cross-surface-availability).
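
A synchronization process could start by comparing what Git holds with what each surface last received. This sketch assumes that your own pipeline records a revision identifier (such as a commit hash) at upload time, and that every Skill belongs on every listed surface. The `find_drift` function and its status labels are hypothetical.

```python
def find_drift(source, surfaces):
    """Hypothetical helper: compare Git state with recorded deployments.

    source maps Skill name to its revision in Git. surfaces maps a surface
    name to the same kind of mapping, as recorded by your own pipeline.
    Assumption: every Skill in source should exist on every surface.
    """
    drift = []
    for surface, deployed in sorted(surfaces.items()):
        for name in sorted(set(source) | set(deployed)):
            if name not in deployed:
                drift.append((surface, name, "missing"))
            elif name not in source:
                drift.append((surface, name, "untracked"))  # not in Git
            elif deployed[name] != source[name]:
                drift.append((surface, name, "out of sync"))
    return drift
```

Untracked entries deserve the most attention, because they might have bypassed code review.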

## Next steps

<CardGroup cols={2}>
  <Card title="Agent Skills" icon="book-open" href="https://platform.claude.com/docs/en/agents-and-tools/agent-skills/overview">
    Architecture and platform details
  </Card>

  <Card title="Skill authoring best practices" icon="lightbulb" href="https://platform.claude.com/docs/en/agents-and-tools/agent-skills/best-practices">
    Authoring guidance for Skill creators
  </Card>

  <Card title="Using Agent Skills with the API" icon="code" href="https://platform.claude.com/docs/en/build-with-claude/skills-guide">
    Upload and manage Skills programmatically
  </Card>
</CardGroup>