---
title: Claude API skill
url: https://platform.claude.com/docs/en/agents-and-tools/agent-skills/claude-api-skill
description: An open-source Agent Skill that provides Claude with up-to-date API reference material, SDK documentation, and best practices for building applications with the Claude API and Claude Managed Agents.
---

The `claude-api` skill is an open-source [Agent Skill](https://platform.claude.com/docs/en/agents-and-tools/agent-skills/overview) that provides Claude with detailed, up-to-date reference material for building applications on two Anthropic surfaces:

* **Messages API:** The primary surface for single requests, streaming chat, tool use, batch processing, prompt caching, structured outputs, and custom agent loops
* **Claude Managed Agents (beta):** A surface for server-managed, stateful agents with Anthropic-hosted tool execution, persistent agent configs, and per-session sandboxes

It covers eight programming languages for both the Messages API and Managed Agents: Python, TypeScript, C#, Go, Java, PHP, Ruby, and cURL.

The skill comes bundled with [Claude Code](https://code.claude.com/docs/en/overview) and is also available in the open-source [Anthropic skills repository](https://github.com/anthropics/skills), where you can install it in any environment that supports Agent Skills.

The skill uses [progressive disclosure](https://platform.claude.com/docs/en/agents-and-tools/agent-skills/overview#how-skills-work) to keep context efficient: Claude loads only the documentation relevant to your project’s language, surface (Messages API or Managed Agents), and the specific task at hand (tool use, streaming, batches, and so on), rather than loading everything at once.
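
As a rough illustration, you can picture this selection as a filter over three keys. The following minimal sketch uses a few file paths from the skill’s layout; `Doc` and `select_docs` are invented for this example.

```python
from typing import List, NamedTuple, Optional


class Doc(NamedTuple):
    path: str
    language: Optional[str]  # None: applies to every language
    surface: str
    task: Optional[str]  # None: applies to every task


# A few of the skill's files.
CATALOG = [
    Doc("shared/model-migration.md", None, "messages", "model-migration"),
    Doc("python/claude-api/README.md", "python", "messages", None),
    Doc("python/claude-api/tool-use.md", "python", "messages", "tool-use"),
    Doc("python/claude-api/batches.md", "python", "messages", "batches"),
    Doc("go/claude-api/tool-use.md", "go", "messages", "tool-use"),
]


def select_docs(language: str, surface: str, task: str) -> List[str]:
    """Return only the docs that match the language, surface, and task."""
    return [
        doc.path
        for doc in CATALOG
        if doc.surface == surface
        and doc.language in (None, language)
        and doc.task in (None, task)
    ]


print(select_docs("python", "messages", "tool-use"))
# ['python/claude-api/README.md', 'python/claude-api/tool-use.md']
```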

## What the skill provides

When triggered, the skill equips Claude with:

**For the Messages API:**

* **Language-specific SDK documentation:** Installation, quick start, common patterns, and error handling for your project’s language
* **Tool use guidance:** Language-specific examples and [conceptual foundations](https://platform.claude.com/docs/en/agents-and-tools/tool-use/overview) for function calling, including the beta tool runner where available
* **Streaming patterns:** Implementation details for building chat UIs and handling incremental display
* **Batch processing:** Offline batch processing at 50 percent of the standard cost
* **Prompt caching:** Designing stable prefixes, placing breakpoints, and auditing for changes that silently invalidate the cache
* **Model migration:** Step-by-step guidance for [migrating to a newer Claude model](https://platform.claude.com/docs/en/agents-and-tools/agent-skills/claude-api-skill#migrating-to-a-newer-claude-model), including breaking changes and behavior shifts, available through the `/claude-api migrate` subcommand
* **Preserved thinking migration:** Finding, measuring, and fixing the history edits that invalidate `thinking` blocks, available through the `/claude-api preserved-thinking-migration` subcommand
* **User profile setup:** Changing your code to [create user profiles and attribute requests](https://platform.claude.com/docs/en/manage-claude/user-profiles/attribute-requests) for the end customers who use Claude through your product, available through the `/claude-api user-profiles` subcommand of the skill bundled with the latest version of Claude Code
* **Customer ZDR eligibility:** Writing code to [check which end customers are eligible](https://platform.claude.com/docs/en/manage-claude/user-profiles/check-eligibility) for zero data retention (ZDR), available through the `/claude-api customer-zdr-eligibility` subcommand
* **Current model information:** Model IDs, context window sizes, and pricing
* **Common pitfalls:** Detailed guidance on avoiding frequent mistakes when integrating with the API

The `customer-zdr-eligibility` subcommand needs the latest version of Claude Code. It isn’t available when telemetry is off, or when Claude Code runs through a cloud platform or a [Claude apps gateway](https://code.claude.com/docs/en/claude-apps-gateway).
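
To make the prompt caching item concrete, here is a minimal sketch of one change that silently invalidates a cache: a timestamp placed before the breakpoint. The prompt text and helper names are hypothetical, `model` and `max_tokens` are omitted, and a real prefix must also meet the model’s minimum cacheable length.

```python
import json

# Assumption: hypothetical prompt, too short to be cached in practice.
INSTRUCTIONS = "Answer questions about the product manual."
BREAKPOINT = {"type": "ephemeral"}


def unstable_request(question: str, now: str) -> dict:
    """The timestamp sits inside the cached block, so the prefix keeps changing."""
    text = f"Time: {now}. {INSTRUCTIONS}"
    return {
        "system": [{"type": "text", "text": text, "cache_control": BREAKPOINT}],
        "messages": [{"role": "user", "content": question}],
    }


def stable_request(question: str, now: str) -> dict:
    """The timestamp moves after the breakpoint, so the prefix stays identical."""
    return {
        "system": [{"type": "text", "text": INSTRUCTIONS, "cache_control": BREAKPOINT}],
        "messages": [{"role": "user", "content": f"Time: {now}. {question}"}],
    }


def same_prefix(first: dict, second: dict) -> bool:
    """Compare the serialized system blocks of two requests."""
    return json.dumps(first["system"]) == json.dumps(second["system"])


for build in (unstable_request, stable_request):
    print(build.__name__, same_prefix(build("Hi", "09:00"), build("Hi", "09:01")))
# unstable_request False
# stable_request True
```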

**For Managed Agents (beta):**

* **Onboarding flow:** An interview-driven walkthrough for setting up a new Managed Agent, available through the `/claude-api managed-agents-onboard` subcommand
* **Security guide check:** A read-only check of an agent’s settings against [Secure your Managed Agents deployment](https://platform.claude.com/docs/en/managed-agents/secure-deployment), available through the `/claude-api managed-agents-secure` subcommand of the skill bundled with Claude Code
* **Language-specific Managed Agents docs:** Creating persistent agents, starting sessions, streaming events, and handling tool confirmations for Python, TypeScript, C#, Go, Java, PHP, Ruby, and cURL
* **Client patterns:** Lossless stream reconnection, using `processed_at` to tell queued events from processed ones, interrupt handling, file-mount pitfalls, and credential handling
* **Deployment constraints:** Which platforms support Managed Agents, and the Messages API with tool use as the alternative on platforms that don’t
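
One way to reconnect without losing events is to read the session’s history, continue with the live stream, and skip anything already handled. This is a minimal sketch under two assumptions: each event carries a stable `id`, and the history can be listed. The `resume_events` helper and the event shapes are hypothetical and may differ from the pattern the skill recommends.

```python
from itertools import chain
from typing import Iterable, Iterator, Set


def resume_events(
    seen_ids: Set[str], history: Iterable[dict], live: Iterable[dict]
) -> Iterator[dict]:
    """Yield each unseen event once: missed history first, then live events."""
    for event in chain(history, live):
        # Assumption: every event has a stable, unique "id" field.
        if event["id"] not in seen_ids:
            seen_ids.add(event["id"])
            yield event


seen = {"e1", "e2"}  # handled before the connection dropped
history = [{"id": "e1"}, {"id": "e2"}, {"id": "e3"}]
live = [{"id": "e3"}, {"id": "e4"}]  # overlaps with the history
resumed = [event["id"] for event in resume_events(seen, history, live)]
print(resumed)  # ['e3', 'e4']
```

Opening the live stream before listing the history makes the two sources overlap instead of leaving a gap, and the ID check removes the overlap.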

## When the skill activates

The skill activates in two ways:

**Automatic activation** occurs when:

* Your code imports an Anthropic SDK (`anthropic` for Python, `@anthropic-ai/sdk` for TypeScript/JavaScript)
* You ask Claude to help build, debug, or optimize something with the Claude API, an Anthropic SDK, or Managed Agents
* You add, modify, or tune a Claude feature in a file (prompt caching, adaptive thinking, compaction, tool use, batch, files, citations, memory) or a model reference

**Manual invocation** occurs when you type `/claude-api`, optionally followed by a subcommand or a plain-language request, in any environment where the skill is installed.

The skill does not activate for general programming tasks, ML/data-science work, or code that imports other AI SDKs (such as the OpenAI SDK).
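
The import criterion can be approximated with two patterns. This sketch only illustrates which lines count as an Anthropic SDK import; the regular expressions and the `imports_anthropic_sdk` helper are assumptions, not the mechanism that triggers the skill.

```python
import re

# Assumption: illustrative patterns, not the skill's activation logic.
PYTHON_IMPORT = re.compile(r"^\s*(?:import|from)\s+anthropic\b", re.MULTILINE)
JS_IMPORT = re.compile(r"""['"]@anthropic-ai/sdk(?:/[^'"]*)?['"]""")


def imports_anthropic_sdk(source: str) -> bool:
    """Return True if the source appears to import the Python or JS/TS SDK."""
    return bool(PYTHON_IMPORT.search(source) or JS_IMPORT.search(source))


print(imports_anthropic_sdk("from anthropic import Anthropic"))  # True
print(imports_anthropic_sdk('import Anthropic from "@anthropic-ai/sdk";'))  # True
print(imports_anthropic_sdk("import openai"))  # False
```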

## Supported languages

The skill detects your project’s language automatically by examining project files (for example, `requirements.txt` for Python, `tsconfig.json` for TypeScript, `go.mod` for Go) and loads the appropriate documentation.

| Language | Messages API SDK | Tool runner | Managed Agents |
| ----- | ----- | ----- | ----- |
| Python | Yes | Yes (beta) | Yes (beta) |
| TypeScript | Yes | Yes (beta) | Yes (beta) |
| C# | Yes | Yes (beta) | Yes (beta) |
| Go | Yes | Yes (beta) | Yes (beta) |
| Java | Yes | Yes (beta) | Yes (beta) |
| PHP | Yes | Yes (beta) | Yes (beta) |
| Ruby | Yes | Yes (beta) | Yes (beta) |
| cURL | Yes | N/A | Yes (beta) |

If your project uses multiple languages, Claude asks which one applies. For unsupported languages (such as Rust, Swift, and C++), the skill provides cURL or raw HTTP examples.
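
These rules can be sketched as a small decision function. It uses only the three marker files named in this section. The `choose_docs` helper and its return values are invented for illustration.

```python
from typing import Iterable

# Only the example marker files from this section; the skill may check others.
MARKERS = {
    "requirements.txt": "python",
    "tsconfig.json": "typescript",
    "go.mod": "go",
}


def choose_docs(filenames: Iterable[str]) -> str:
    """Pick one language, ask when several match, or report that none match."""
    found = sorted({MARKERS[name] for name in filenames if name in MARKERS})
    if len(found) == 1:
        return found[0]
    if found:
        return "ask: " + " or ".join(found)
    return "no match"


print(choose_docs(["go.mod", "main.go"]))  # go
print(choose_docs(["requirements.txt", "tsconfig.json"]))  # ask: python or typescript
print(choose_docs(["notes.txt"]))  # no match
```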

## How to use the skill

### In Claude Code (bundled)

The skill ships with [Claude Code](https://code.claude.com/docs/en/overview) and requires no installation. When you ask Claude to help build something with the Claude API, or when your project already imports an Anthropic SDK, the skill activates automatically.

You can also invoke it directly:

```text
/claude-api
```

For more about how bundled skills work in Claude Code, see the [Claude Code skills documentation](https://code.claude.com/docs/en/skills#bundled-skills).

### From the skills repository

The skill source is available in the [Anthropic skills repository](https://github.com/anthropics/skills). You can install it using the `npx` command:

```bash
npx skills add https://github.com/anthropics/skills --skill claude-api
```

Or ask Claude Code to install it as a [Claude Code plugin](https://code.claude.com/docs/en/plugins):

```text
Install the claude-api plugin from the anthropics/skills plugin marketplace
```

<Accordion title="Manual install commands">
  ```text wrap
  /plugin marketplace add anthropics/skills
  /plugin install claude-api@anthropic-agent-skills
  ```
</Accordion>

## Migrating to a newer Claude model

To migrate a codebase to a newer Claude model, run the skill’s `migrate` subcommand:

```text
/claude-api migrate this project to the latest Claude Opus model
```

To migrate part of a project, name the scope in your prompt:

**Migrate one directory:**

```text
/claude-api migrate everything under src/ to the latest Claude Opus model
```

**Migrate specific files:**

```text
/claude-api migrate apps/api.py and apps/worker.py to the latest Claude Opus model
```

If the scope is unclear, such as when you name only the target model, the skill asks before it edits. You can choose the entire working directory, a subdirectory, or a list of files. The skill asks the same question for Messages API and Managed Agents code.

As it edits, the skill explains what it changes and why. It finishes with a checklist of what to verify yourself, typically integration tests, prompts that control length, and new cost and rate limit baselines.

A migration covers:

* **Model ID swaps**, including typed SDK constants (`Model.CLAUDE_OPUS_4_8` → `Model.CLAUDE_OPUS_5_5`) across all supported languages, and classifying each file as a caller, a model definer, or an opaque string reference before editing

* **Cloud platform detection**, preserving platform-specific model ID formats (for example, the `anthropic.` prefix on Amazon Bedrock) and skipping changes for features that are unavailable on partner-operated platforms

* **Breaking parameter changes**, such as removing `temperature`, `top_p`, and `top_k` for Claude Opus 4.8 and Claude Opus 4.7, and converting `thinking: {type: "enabled", budget_tokens: N}` to `thinking: {type: "adaptive"}`

* **Prefill replacement**, converting assistant-message prefill patterns to [structured outputs](https://platform.claude.com/docs/en/build-with-claude/structured-outputs) where applicable

* **Beta header cleanup**, removing beta headers that the target model doesn’t require (for example, `effort-2025-11-24`, `fine-grained-tool-streaming-2025-05-14`, `interleaved-thinking-2025-05-14`) and switching back from `client.beta.messages.create()` to `client.messages.create()`, or the equivalent call in these languages:

  * Go: `client.Beta.Messages.New()` → `client.Messages.New()`
  * Java: `client.beta().messages().create()` → `client.messages().create()`
  * C#: `client.Beta.Messages.Create()` → `client.Messages.Create()`
  * PHP: `$client->beta->messages->create()` → `$client->messages->create()`

* **Effort calibration**, recommending an `output_config.effort` starting point for the target model (for example, the default `high` on Claude Opus 5, and `xhigh` for coding and agentic use cases on Claude Opus 4.8 and Claude Opus 4.7)

* **Prompt-behavior tuning**, flagging length-control, tool-triggering, subagent, and instruction-following prompts that might behave differently on the target model

* **Silent default handling**, opting back into thinking summarization (`thinking.display: "summarized"`) when reasoning is surfaced to users on Claude Opus 4.8 and Claude Opus 4.7

* **Refusal handling**, adding a check for `stop_reason: "refusal"` before reading response content, and updating fallback code written against earlier preview shapes

* **Fallback setup**, adding code that retries refused requests with [server-side fallback](https://platform.claude.com/docs/en/build-with-claude/refusals-and-fallback/server-side-fallback) (typically `fallbacks: "default"`), the [SDK middleware](https://platform.claude.com/docs/en/build-with-claude/refusals-and-fallback/client-side-fallback), or a [fallback credit](https://platform.claude.com/docs/en/build-with-claude/fallback-credit), for these target models:

  * Claude Fable 5.2, Claude Fable 5.1, and Claude Fable 5
  * Claude Opus 5.6, Claude Opus 5.5, and Claude Opus 5
  * Claude Sonnet 5.6 and Claude Sonnet 5.5
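
The skill edits your source files, but the effect of several of these changes is easiest to see on a single request. The following minimal sketch applies the model swap, parameter, thinking, and beta header rules from this list to a dictionary of request arguments, assuming a target such as Claude Opus 4.8 or Claude Opus 4.7. The `migrate_request` helper and the model IDs are hypothetical, and the Amazon Bedrock handling covers only the `anthropic.` prefix.

```python
import copy

REMOVED_PARAMS = ("temperature", "top_p", "top_k")
UNNEEDED_BETAS = {
    "effort-2025-11-24",
    "fine-grained-tool-streaming-2025-05-14",
    "interleaved-thinking-2025-05-14",
}


def migrate_request(request: dict, target: str, show_reasoning: bool = False) -> dict:
    """Hypothetical helper: return migrated arguments, leaving the input unchanged."""
    migrated = copy.deepcopy(request)

    # Preserve the `anthropic.` prefix used on Amazon Bedrock.
    prefix = "anthropic." if request["model"].startswith("anthropic.") else ""
    migrated["model"] = prefix + target

    for name in REMOVED_PARAMS:
        migrated.pop(name, None)

    if migrated.get("thinking", {}).get("type") == "enabled":
        migrated["thinking"] = {"type": "adaptive"}  # drops budget_tokens
        if show_reasoning:
            migrated["thinking"]["display"] = "summarized"

    # Keep the betas key only if some beta is still needed.
    remaining = [b for b in migrated.pop("betas", []) if b not in UNNEEDED_BETAS]
    if remaining:
        migrated["betas"] = remaining
    return migrated


old = {
    "model": "anthropic.old-model-id",  # placeholder ID
    "temperature": 0.2,
    "thinking": {"type": "enabled", "budget_tokens": 4096},
    "betas": ["effort-2025-11-24"],
}
print(migrate_request(old, "new-model-id"))
# {'model': 'anthropic.new-model-id', 'thinking': {'type': 'adaptive'}}
```

When no `betas` remain, the call site can move from `client.beta.messages.create()` back to `client.messages.create()`.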

For the full list of changes that each of the latest models needs, see [Migration guides](https://platform.claude.com/docs/en/about-claude/models/migration-guide).
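
The refusal check and the retry share one rule: inspect `stop_reason` before reading content. This minimal sketch shows that ordering with a hand-written client-side retry, which is a stand-in and not server-side fallback, the SDK middleware, or a fallback credit. The `send` callable, `RefusedError`, `complete_with_fallback`, and the model IDs are hypothetical.

```python
from typing import Callable


class RefusedError(RuntimeError):
    """Hypothetical error for when every model refuses the request."""


def complete_with_fallback(
    send: Callable[[dict], dict], request: dict, fallback_model: str
) -> str:
    """Try the requested model, then the fallback, and return the text."""
    for model in (request["model"], fallback_model):
        response = send({**request, "model": model})
        # Check stop_reason before reading any content.
        if response["stop_reason"] != "refusal":
            return "".join(
                block["text"] for block in response["content"] if block["type"] == "text"
            )
    raise RefusedError("both models refused the request")


def fake_send(request: dict) -> dict:
    """Assumption: offline stand-in for an API call; the primary model refuses."""
    if request["model"] == "primary-model":
        return {"stop_reason": "refusal", "content": []}
    return {"stop_reason": "end_turn", "content": [{"type": "text", "text": "Hello"}]}


print(complete_with_fallback(fake_send, {"model": "primary-model"}, "backup-model"))
# Hello
```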

## Checking an integration for preserved thinking

[Preserved thinking](https://platform.claude.com/docs/en/build-with-claude/preserved-thinking) keeps a `thinking` block valid only while the `system` prompt, `tools`, and messages before it stay unchanged. To find and fix the places where your code edits that history, open the repository that builds your requests and invoke the `preserved-thinking-migration` subcommand:

```text
/claude-api preserved-thinking-migration
```

The skill works through five steps:

1. **Scope:** Checks whether your integration is affected, then sends three test requests to confirm that the API reports a deliberate edit.
2. **Find:** Captures a few of your own multi-turn sessions, diffs consecutive requests, and lists each place your code edits the prefix.
3. **Measure:** Replays the sessions with `"drop_block"` and reports which conversations lose `thinking` blocks, at which turn, and why.
4. **Fix:** Replaces each edit with the matching pattern in [Change tools or instructions without failing the prefix check](https://platform.claude.com/docs/en/build-with-claude/preserved-thinking/change-tools-or-instructions), and measures again after each one.
5. **Report:** Summarizes each cause, the change made for it, and the counts before and after.
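
The **Find** step rests on one property: each request should only append to the previous one. A minimal sketch of that diff follows, assuming captured requests are plain dictionaries and that simple equality approximates the API’s own prefix check. The helper names and the sample session are hypothetical.

```python
from typing import Dict, List


def find_prefix_edits(previous: dict, current: dict) -> List[str]:
    """List the parts of the previous request that the current one changed."""
    edits = [f for f in ("system", "tools") if previous.get(f) != current.get(f)]
    new_messages = current["messages"]
    for index, message in enumerate(previous["messages"]):
        # Assumption: plain equality stands in for the API's prefix check.
        if index >= len(new_messages) or new_messages[index] != message:
            edits.append(f"messages[{index}]")
            break  # report only the first diverging message
    return edits


def audit_session(requests: List[dict]) -> Dict[int, List[str]]:
    """Map each 1-based turn number to the prefix edits it introduced."""
    report = {}
    for turn, (previous, current) in enumerate(zip(requests, requests[1:]), start=2):
        edits = find_prefix_edits(previous, current)
        if edits:
            report[turn] = edits
    return report


q1 = {"role": "user", "content": "First question"}
a1 = {"role": "assistant", "content": "First answer"}
q2 = {"role": "user", "content": "Second question"}
session = [
    {"system": "v1", "messages": [q1]},
    {"system": "v1", "messages": [q1, a1, q2]},  # append only
    {"system": "v2", "messages": [q2]},  # new prompt and trimmed history
]
print(audit_session(session))  # {3: ['system', 'messages[0]']}
```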

If your project has an eval, the skill also compares scores and token usage with and without dropped `thinking` blocks.

The test requests and replays are real Messages API requests, billed at the model’s normal rates. Each replay requests only a few output tokens and sets `tool_choice` to `none`, so no tool runs. The skill states the cost and asks for your approval before it sends them.
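
The following sketch shows how a captured request might become a low-cost replay, and why input tokens make up most of the bill. The output cap of 16 tokens, the token counts, the per-million-token rates, and the helper names are placeholders, not real prices or the skill’s values. The `"drop_block"` setting is left out, and the estimate ignores prompt caching.

```python
from typing import List

REPLAY_MAX_TOKENS = 16  # Assumption: placeholder for "a few output tokens".


def to_replay(request: dict) -> dict:
    """Keep system, tools, and messages intact; cap output and disable tool calls."""
    return {
        **request,
        "max_tokens": REPLAY_MAX_TOKENS,
        "tool_choice": {"type": "none"},
    }


def estimate_cost(input_tokens: List[int], input_rate: float, output_rate: float) -> float:
    """Estimate the cost of one replay per entry; rates are per million tokens."""
    output_tokens = REPLAY_MAX_TOKENS * len(input_tokens)
    return (sum(input_tokens) * input_rate + output_tokens * output_rate) / 1_000_000


# Assumption: placeholder token counts and rates, not published pricing.
cost = estimate_cost([10_000, 14_000, 18_000], input_rate=5.0, output_rate=25.0)
print(f"{cost:.4f}")  # 0.2112
```

The replay keeps the `tools` list because it is part of the prefix being measured, and uses `tool_choice` to prevent tool calls instead.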

## Setting up a Managed Agent

To scaffold a new Managed Agent, invoke the `managed-agents-onboard` subcommand:

```text
/claude-api managed-agents-onboard
```

The skill runs an interview that walks you through the Managed Agents mental model (Agent configs versus Sessions). It then drafts an agent config from a template, configures environments and tools, sets up the session loop, and generates runnable code for your language. The skill also covers the mandatory **Agent (once) → Session (every run)** flow: `model`, `system`, and `tools` live on the agent, never on the session, so you create each agent once and reference it by ID.
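
A minimal sketch of that flow follows. It uses an in-memory stand-in, so `FakeBackend`, its method names, the ID format, and the model ID are hypothetical and do not reflect the SDK’s signatures.

```python
import itertools

AGENT_ONLY_FIELDS = {"model", "system", "tools"}


class FakeBackend:
    """Assumption: in-memory stand-in, not the Managed Agents API."""

    def __init__(self) -> None:
        self._ids = itertools.count(1)
        self.agents = {}
        self.sessions = {}

    def create_agent(self, **config) -> str:
        agent_id = f"agent_{next(self._ids)}"
        self.agents[agent_id] = config
        return agent_id

    def create_session(self, agent_id: str, **options) -> str:
        # A session references an agent by ID and never redefines its config.
        misplaced = sorted(AGENT_ONLY_FIELDS.intersection(options))
        if misplaced:
            raise ValueError(f"set these on the agent: {misplaced}")
        if agent_id not in self.agents:
            raise KeyError(agent_id)
        session_id = f"session_{next(self._ids)}"
        self.sessions[session_id] = agent_id
        return session_id


backend = FakeBackend()

# Once, at setup time: create the agent and store its ID.
agent_id = backend.create_agent(model="model-id", system="Be concise.", tools=[])

# Every run: start a new session against the stored ID.
for _ in range(3):
    backend.create_session(agent_id)

print(len(backend.agents), len(backend.sessions))  # 1 3
```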

Managed Agents requires the `managed-agents-2026-04-01` beta header, which the SDK sets automatically for all `client.beta.agents.*`, `client.beta.environments.*`, `client.beta.sessions.*`, and `client.beta.vaults.*` calls.

## Checking a Managed Agents deployment

To compare an agent’s settings with the guide [Secure your Managed Agents deployment](https://platform.claude.com/docs/en/managed-agents/secure-deployment), invoke the `managed-agents-secure` subcommand of the skill bundled with Claude Code:

```text
/claude-api managed-agents-secure
```

Add the agent’s ID after the subcommand; if you omit it, the skill asks for it. The skill fetches the guide, then reads the agent, its recent sessions and [scheduled deployments](https://platform.claude.com/docs/en/managed-agents/scheduled-deployments), and the environments and vaults they use. Unless you ask it not to, it also searches the current folder’s files for text that looks like a secret key and lists only the names of matching files. The check changes nothing. The report lists each setting to change with its recommended value, the questions only you can answer, and what the skill did not read.
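
A names-only search keeps the secrets themselves out of the report. Here is a minimal sketch of such a search; the key pattern, the `files_with_possible_keys` helper, and the sample files are assumptions, not the patterns the skill uses.

```python
import re
import tempfile
from pathlib import Path
from typing import List

# Assumption: illustrative pattern that misses many real key formats.
KEY_PATTERN = re.compile(r"sk-[A-Za-z0-9_-]{20,}")


def files_with_possible_keys(root: Path) -> List[str]:
    """Return relative file names only, never the matched text."""
    matches = []
    for path in sorted(root.rglob("*")):
        if not path.is_file():
            continue
        text = path.read_text(encoding="utf-8", errors="ignore")
        if KEY_PATTERN.search(text):
            matches.append(path.relative_to(root).as_posix())
    return matches


with tempfile.TemporaryDirectory() as tmp:
    folder = Path(tmp)
    (folder / "settings.env").write_text("KEY=sk-" + "x" * 24)  # fake key
    (folder / "app.py").write_text("print('hello')")
    found = files_with_possible_keys(folder)

print(found)  # ['settings.env']
```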

The skill reads the agent with the `ant` CLI, so first set up the CLI for the agent’s workspace, as the [CLI quickstart](https://platform.claude.com/docs/en/cli-sdks-libraries/cli/quickstart) shows. The subcommand also needs a current version of Claude Code; run `claude update` to upgrade.

## Example usage

Here are examples of tasks the skill helps Claude handle:

**Building a chat application:**

```text
Build a streaming chat UI with the Claude API in TypeScript
```

**Migrating an existing project:**

```text
/claude-api migrate this codebase to the latest Claude Opus model and re-tune effort
```

**Onboarding a new Managed Agent:**

```text
/claude-api managed-agents-onboard
```

In each case, the skill loads the relevant language-specific documentation and guides Claude through the implementation using current API patterns and best practices.

## Next steps

<CardGroup cols={2}>
  <Card title="Agent Skills" icon="graduation-cap" href="https://platform.claude.com/docs/en/agents-and-tools/agent-skills/overview">
    Learn about how Agent Skills work and the progressive disclosure model
  </Card>

  <Card title="Client SDKs" icon="code" href="https://platform.claude.com/docs/en/cli-sdks-libraries/overview">
    Browse the official Anthropic SDKs for all supported languages
  </Card>

  <Card title="Skills repository" icon="github-logo" href="https://github.com/anthropics/skills">
    Explore the public Anthropic skills repository on GitHub
  </Card>
</CardGroup>
